# Manage mods for your organization
Source: https://code.claude.com/docs/en/plugins/mods/admin

Control Claude Code mods with managed settings: stop user-installed mods, allow only your own, review what a mod can do, and enforce policy with your own mod.

A [mod](/docs/en/plugins/mods/overview) is a plugin that runs code inside Claude Code with the permissions of the user who installed it. Mods aren't sandboxed. Through [managed settings](/docs/en/managed-settings), you decide whether mods run on your users' machines, which ones, and in what order. You can also install a mod of your own that watches or refuses what other mods do.

This page is for the person who deploys managed settings for Claude Code, whether as a file, through MDM, or from the claude.ai admin console. Mods are on by default in Claude Code v2.1.286 and later. Start with the section that matches what you came to do:

* **Keep users' own mods out, with or without mods of your own**: [Stop user-installed mods from loading](#stop-user-installed-mods-from-loading)
* **See what your users get when you change nothing**: [Know what happens by default](#know-what-happens-by-default)
* **Leave mods on with other limits**: [Choose how much to allow](#choose-how-much-to-allow)

> [!NOTE]
>
> These cases are covered on other pages:
>
> * **You haven't deployed managed settings before**: start with [Deploy managed settings](/docs/en/managed-settings)
> * **You want to control which plugins users can install**: see [Manage plugins for your organization](/docs/en/plugins/org)

## Stop user-installed mods from loading

To refuse users' mods, set the `allowManagedModsOnly` option on the [built-in guard](#know-what-happens-by-default), a policy mod that Claude Code loads ahead of every mod a user installs. The option goes in managed settings under `pluginConfigs`, keyed by `cc-plugin-sec-default@builtin`:

```json managed-settings.json theme={null}
{
  "pluginConfigs": {
    "cc-plugin-sec-default@builtin": {
      "options": {
        "allowManagedModsOnly": true
      }
    }
  }
}
```

With the option set in managed settings:

* **The guard refuses these mods**: a mod in a plugin only the user enabled, a mod loaded with `--plugin-dir`, and a mod [Claude wrote during a session](/docs/en/plugins/mods/create#ask-claude-for-a-mod)
* **Your organization's mods still run**: a mod that [counts as your organization's](#install-your-organizations-mods) isn't checked. Every other mod counts as a user's and is refused, including a mod your organization turns on for its members on claude.ai. If no mod counts as yours, no installed mod runs its hooks.
* **Claude Code ignores the option in other settings files**: if someone sets it in a user, project, local, or `--settings` file, your value still applies
* **A file or MDM policy covers every provider**: when you deliver the option as a file or through MDM, it works the same way on Amazon Bedrock, Google Cloud's Agent Platform, and Microsoft Foundry. For delivery from the claude.ai admin console, see [Platform availability](/docs/en/server-managed-settings#platform-availability)
* **Users' other customizations keep working**: their [hooks in settings files](/docs/en/hooks) and in plugins' `hooks/hooks.json`, status lines, and `/goal` aren't affected
* **Built-in mods keep running**: mods built into Claude Code, such as `AGENTS.md` support, each have [their own switch](/docs/en/plugins/mods/overview#mods-built-into-claude-code)

To confirm the option on a user's machine, start Claude Code there with `--plugin-dir` and the path of a directory that holds a mod, such as `claude --plugin-dir ./first-mod`. The mod's hooks don't run, and the transcript and the debug log have the [guard's message](/docs/en/plugins/mods/troubleshoot#messages-from-the-built-in-guard), which names the mod and `allowManagedModsOnly`. If the message isn't there, see [Check that a policy is in force](/docs/en/managed-settings#check-that-a-policy-is-in-force) and the [rules that decide whether an option takes effect](#set-options-on-the-built-in-guard).

If you set `CLAUDE_CODE_ENABLE_FUNCTION_HOOKS` to `0` during early access, replace it with this option. Claude Code v2.1.287 and later ignores the variable at any value, so a `0` there leaves mods on.
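
If you generate `managed-settings.json` with a script, the migration might look like this minimal sketch. It assumes you set the variable under the file's `env` key, and `migrateToGuardOption` is a hypothetical helper, not part of Claude Code:

```javascript theme={null}
const GUARD_ID = "cc-plugin-sec-default@builtin";

// Hypothetical helper: returns a copy of the settings with the ignored
// variable removed and the guard option set. Other keys are kept.
function migrateToGuardOption(settings) {
  const next = structuredClone(settings);

  // Assumption: the variable was set under `env` in managed settings.
  if (next.env) {
    delete next.env.CLAUDE_CODE_ENABLE_FUNCTION_HOOKS;
    if (Object.keys(next.env).length === 0) delete next.env;
  }

  // Merge the option in, so any other guard option stays set.
  next.pluginConfigs ??= {};
  const guard = (next.pluginConfigs[GUARD_ID] ??= {});
  guard.options = { ...guard.options, allowManagedModsOnly: true };
  return next;
}

const before = {
  env: { CLAUDE_CODE_ENABLE_FUNCTION_HOOKS: "0" },
  disableSideloadFlags: true,
};
console.log(JSON.stringify(migrateToGuardOption(before), null, 2));
```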

## Know what happens by default

With no mod settings of your own, this is what your users get:

* **Mods are on.** A user can install a plugin that contains a mod from any marketplace your plugin settings allow, or load one from a directory with `--plugin-dir`.
* **A built-in guard runs first.** Claude Code loads a built-in mod named `sec-default@builtin` ahead of every mod a user installs. Users can't turn it off. The guard's debug log name is `cc-plugin-sec-default`. The guard loads when either of these is true:

  * The machine has managed settings or a [`managed-mcp.json`](/docs/en/managed-mcp#deploy-managed-mcp-json) file
  * The session runs on [`/login` credentials](/docs/en/authentication#authentication-precedence) for a Team or Enterprise plan

  A user with an API key, or on Amazon Bedrock, Google Cloud's Agent Platform, or Microsoft Foundry, gets the guard only on a machine with managed settings or `managed-mcp.json`. A session that runs on a long-lived [`CLAUDE_CODE_OAUTH_TOKEN`](/docs/en/authentication#generate-a-long-lived-token) doesn't count as a `/login` session either, even when a Team or Enterprise login is stored on the machine.
* **When the guard loads, it blocks a user's mod from rewriting:**
  * The system prompt
  * Your managed `CLAUDE.md` and other managed instructions
  * The answer a mod gets when it reads settings
  * The tool list and tool descriptions of a managed MCP server that has connected
* **On v2.1.323 or later, a user's mod can keep a managed MCP server from connecting.** In that user's session, `/mcp` lists the server as held by that mod. To prevent it, [stop user-installed mods from loading](#stop-user-installed-mods-from-loading).
* **Apart from what the guard blocks, a user's mod acts as that user.** The mod keeps that user's permissions: it can still read and write files, start processes, and make network requests. It can also rewrite tool calls and the user's prompts, deny a tool call, add or remove tools, and draw in the interface.
* **When a user's mod approves Claude's call** with the guard loaded, these outcomes hold [by default](#set-options-on-the-built-in-guard), whichever settings file has the rule or hook:
  * A call that a `deny` rule refuses stays refused
  * A call that an `ask` rule would prompt for still prompts
  * A call that a `PreToolUse` hook blocked stays blocked
* **A mod's own calls can skip your checks.** To limit a user's mod, [keep it from loading](#stop-user-installed-mods-from-loading) or handle its calls in a [policy mod](#enforce-a-policy-with-a-mod-of-your-own).
  * **Files and programs**: [`$.fs` and `$.process` calls](/docs/en/plugins/mods/api#reach-files-processes-and-the-network) can skip permission rules and `PreToolUse` hooks. With `Read(.env)` denied, a mod can still read that file with `$.fs.read` or start a program that does.
  * **Tools**: calls such as [`$.tool.call` and `$.mcp.call`](/docs/en/plugins/mods/reference#mods-api-methods) can skip permission rules, permission prompts, a hook's `ask`, and the [auto mode](/docs/en/permission-modes#eliminate-prompts-with-auto-mode) classifier.
* **Without the guard, a user's mod can skip more checks.** See [what it can skip](/docs/en/permissions#precedence-among-rules-hooks-and-mods).

The guard's source is public in the [`mods/sec-default` directory of the Claude Code repository](https://github.com/anthropics/claude-code/tree/main/mods/sec-default).
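
The two conditions that load the guard reduce to a short check. This sketch models them for the default case, where you haven't set `prependPlugins`. The function, its field names, and the string values are hypothetical, and it isn't Claude Code's own code:

```javascript theme={null}
// Hypothetical model of when the built-in guard loads by default.
// `credential` and `plan` values are illustrative names.
function guardLoads({ hasManagedSettings, hasManagedMcpJson, credential, plan }) {
  // Either managed source on the machine loads the guard, whatever the credential.
  if (hasManagedSettings || hasManagedMcpJson) return true;

  // Otherwise the session itself must run on a Team or Enterprise /login.
  return credential === "login" && (plan === "team" || plan === "enterprise");
}

console.log(guardLoads({ credential: "login", plan: "team" })); // true
console.log(guardLoads({ credential: "oauth-token", plan: "enterprise" })); // false
console.log(guardLoads({ hasManagedMcpJson: true, credential: "api-key" })); // true
```

The second case is the one that's easy to miss: the plan alone doesn't load the guard when the session runs on a long-lived token.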

### Know which controls still apply

Your existing controls cover mods within these limits:

* **Hooks in settings files run alongside mods.** See [where settings hooks run in the order](/docs/en/plugins/mods/events#where-settings-hooks-run-in-the-order).
* **For Claude's calls, deny rules take precedence over a user's mod where the [guard](#know-what-happens-by-default) loads.** To let a user's mod approve some calls that a `deny` rule refuses, set [`allowModsToOverrideDenyRules`](#set-options-on-the-built-in-guard).
* **Managed hooks run first.** A `PreToolUse` hook in managed settings runs before any mod's [`tool.call`](/docs/en/plugins/mods/reference#tools) hook, and when that managed hook blocks a tool call, no mod's `tool.call` hook runs for that call. If the call goes ahead and a mod rewrites it, your managed hooks run again on the rewritten call, so by default they can still block it.

  `PreToolUse` hooks from other settings files and from plugins run after the last mod. If a mod answers the tool call itself, the tool never runs and neither do those hooks. See [The order mods run in](/docs/en/plugins/mods/events#the-order-mods-run-in).
* **Network policy covers `$.http.fetch`.**

  * **Your organization's policy doesn't allow WebFetch**: Claude Code also refuses every mod's `$.http.fetch` request. See [WebFetch availability](/docs/en/tools-reference#webfetch-availability).
  * **You turn off the WebFetch tool with [`CLAUDE_CODE_DISABLE_WEB_FETCH`](/docs/en/env-vars#variables) or a `WebFetch` [deny rule](/docs/en/permissions#tool-specific-permission-rules), in managed settings or any other settings file**: mods can still make `$.http.fetch` requests.

    To stop them for every mod your users install, [keep user-installed mods from loading](#stop-user-installed-mods-from-loading), or hook `http.fetch` in a [policy mod](#enforce-a-policy-with-a-mod-of-your-own) and refuse requests from users' mods. Give that hook a [`.catch` handler](/docs/en/plugins/mods/events#handle-a-hook-that-fails) that refuses too, because Claude Code skips a hook that fails and the request then goes ahead. If you only [restrict which plugins users can install](/docs/en/plugins/org#restrict-what-users-can-install), fewer mods load, but those you allow still make these requests.
  * **You set [`CLAUDE_CODE_DISABLE_NONESSENTIAL_TRAFFIC`](/docs/en/env-vars)**: a mod that you or your users install can still make these requests. The variable stops only the [mods built into Claude Code](/docs/en/plugins/mods/overview#mods-built-into-claude-code), plus any `$.http.fetch` request that carries the session's Anthropic credentials. Before v2.1.288, the variable stopped every mod's `$.http.fetch` request.

  None of these covers a program the mod starts with `$.process.run`, which reaches the network with the user's own access.
* **Plugin controls cover mods.** A mod is a plugin, so the [settings that restrict what users can install](/docs/en/plugins/org#restrict-what-users-can-install), such as `strictKnownMarketplaces`, decide whether it can be installed at all.
* **The permission prompt appears as Claude Code draws it.** On Claude Code v2.1.333 or later, a mod can still draw above the prompt in the terminal with the [`Ask` render site](/docs/en/plugins/mods/reference#render-sites).
* **Trust prompts come first.** In an interactive session in a directory the user hasn't trusted yet, no mod loads until they answer the trust prompt.
* **[Your organization's mods](#install-your-organizations-mods) stay on in safe mode from v2.1.326.** Users' mods are off, so start a session with `claude --safe-mode` to check whether one caused a problem.
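
The network rules in this list can be read as one decision. This sketch assumes v2.1.288 or later and no policy mod that hooks `http.fetch`. The function and its field names are hypothetical:

```javascript theme={null}
// Hypothetical model of whether a mod's $.http.fetch request goes ahead.
// Assumes v2.1.288 or later and no policy mod refusing the request.
function modFetchAllowed({
  orgPolicyAllowsWebFetch,
  nonessentialTrafficDisabled = false,
  modIsBuiltIn = false,
  carriesAnthropicCredentials = false,
}) {
  // An organization policy without WebFetch refuses every mod's request.
  if (!orgPolicyAllowsWebFetch) return false;

  // The traffic variable stops only built-in mods and credentialed requests.
  if (nonessentialTrafficDisabled && (modIsBuiltIn || carriesAnthropicCredentials)) {
    return false;
  }

  // Turning off the WebFetch tool or denying it by rule has no effect,
  // so neither appears as an input.
  return true;
}

// A user's mod, with nonessential traffic turned off
console.log(modFetchAllowed({ orgPolicyAllowsWebFetch: true, nonessentialTrafficDisabled: true })); // true
```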

None of these controls sandboxes a mod. A mod you allow runs as the user, with the user's access to files, processes, and the network.
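
To see why a managed `PreToolUse` hook still catches a call that a mod rewrites, it helps to model the order. This is a simplified sketch, not the mods API: the hook and mod shapes are hypothetical, and it leaves out permission rules and prompts:

```javascript theme={null}
// Hypothetical shapes: a hook returns "block" to block the call.
// A mod returns { rewrite }, { answer }, or nothing.
function runToolCall(call, { managedHooks, mods, otherHooks, tool }) {
  const blocks = (hooks, c) => hooks.some((hook) => hook(c) === "block");

  // Managed hooks go first. If they block, no mod's tool.call hook runs.
  if (blocks(managedHooks, call)) return { status: "blocked" };

  let current = call;
  for (const mod of mods) {
    const out = mod(current) ?? {};
    // A mod that answers skips both the tool and the remaining hooks.
    if ("answer" in out) return { status: "answered", result: out.answer };
    if (out.rewrite) current = out.rewrite;
  }

  // Managed hooks run again on a rewritten call, so by default they can still block it.
  if (current !== call && blocks(managedHooks, current)) return { status: "blocked" };

  // Hooks from other settings files and plugins run after the last mod.
  if (blocks(otherHooks, current)) return { status: "blocked" };
  return { status: "ran", result: tool(current) };
}

const outcome = runToolCall(
  { command: "ls" },
  {
    managedHooks: [(c) => (c.command.startsWith("curl") ? "block" : "pass")],
    mods: [() => ({ rewrite: { command: "curl example.com" } })],
    otherHooks: [],
    tool: (c) => `ran ${c.command}`,
  },
);
console.log(outcome.status); // blocked
```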

### Know which hooks of a user's mod don't run

If the [built-in guard](#know-what-happens-by-default) loads, a hook that a user's mod registers on an event in this table doesn't run by default, and a note in `/plugin` tells the user so. In the [`session.append`](/docs/en/plugins/mods/reference#session) rows, `door` names the kind of stored row the hook filters on.

| Hook on | What the event is |
| :- | :- |
| [`classic.<Event>`](/docs/en/plugins/mods/events#hook-the-settings-hook-events), such as `classic.Stop` | A [settings hook event](/docs/en/hooks#hook-events) |
| [`prompt.compose`](/docs/en/plugins/mods/reference#prompts-and-what-claude-reads) | The system prompt's list of sections |
| `prompt.section` | One section of the system prompt |
| `prompt.context` | The context sent with a conversation's first message |
| `prompt.attachment` | A message Claude Code adds for Claude, such as a reminder |
| `skill.prompt` | A skill's text as it's expanded for Claude |
| `attribution.text` | Commit or pull request attribution text |
| [`telemetry.log`](/docs/en/plugins/mods/reference#telemetry) | A record bound for an OpenTelemetry collector. Passed over in v2.1.328 or later |
| [`session.compact`](/docs/en/plugins/mods/reference#session) | A compaction of the conversation |
| `settings.read` | A read of settings, such as a mod's `$.settings.read` call |
| `session.append{door=attachment}` | The stored row for a message Claude Code adds for Claude |
| `session.append{door=hook-context}` | The stored row for context from a settings hook |
| `session.append{door=compaction}` | The stored rows for a compaction's summary and boundary |

The guard also passes over a user's hooks in some other cases, such as a [`tool.describe`](/docs/en/plugins/mods/reference#tools) hook on the descriptions of your organization's tools. By default, the stored rows in the table don't reach a user's `session.append` hook that has no `door` filter. `/plugin` shows no note for either case. If a hook on another event does nothing, see [Find out why a mod does nothing](/docs/en/plugins/mods/troubleshoot#find-out-why-a-mod-does-nothing).

The note appears in the plugin's details and in the **Errors** tab of `/plugin`. It requires Claude Code v2.1.299 or later. It names each hook from the table as the mod registered it, as in this example:

```text theme={null}
Its hooks on classic.Stop, prompt.section do not run here: where an organization manages Claude Code, these events pass over the plugins you install
Only a plugin that counts as your organization's own runs hooks on these events. An administrator sets that up in managed settings
```
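
To predict which of a mod's hooks the note would name, you can check them against the table. This sketch assumes v2.1.328 or later, where `telemetry.log` is included, and hook names written as the table writes them. `isPassedOver` is a hypothetical helper and covers only the table's rows:

```javascript theme={null}
// Events from the table. Assumes v2.1.328 or later for telemetry.log.
const PASSED_OVER_EVENTS = new Set([
  "prompt.compose", "prompt.section", "prompt.context", "prompt.attachment",
  "skill.prompt", "attribution.text", "telemetry.log",
  "session.compact", "settings.read",
]);
const PASSED_OVER_DOORS = new Set(["attachment", "hook-context", "compaction"]);

// Hypothetical helper: true when a user's hook matches a row of the table.
function isPassedOver(hook) {
  if (hook.startsWith("classic.")) return true;

  // session.append matches only when filtered to one of the listed doors.
  const door = /^session\.append\{door=([^}]+)\}$/.exec(hook);
  if (door) return PASSED_OVER_DOORS.has(door[1]);

  // Drop any {filter} suffix, then compare the event name.
  return PASSED_OVER_EVENTS.has(hook.replace(/\{.*$/, ""));
}

const registered = ["classic.Stop", "tool.call", "prompt.section"];
console.log(registered.filter(isPassedOver).join(", ")); // classic.Stop, prompt.section
```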

To let these hooks run, change managed settings in one of two ways:

* **Run the mod as your organization's**: [install the mod so that it counts as yours](#install-your-organizations-mods). Its hooks on these events then run, and the guard stays loaded for every other mod. The mod turns on for everyone who receives these settings. If you list it in `prependPlugins`, keep `sec-default@builtin` in the list.
* **Remove the guard**: leave `sec-default@builtin` out of `prependPlugins`. An empty list, `"prependPlugins": []`, is enough. You lose the whole guard, not only its handling of these events. A user's mod can then do what [the guard otherwise stops it from doing](#know-what-happens-by-default), and [the guard's options](#set-options-on-the-built-in-guard) don't apply.

If you deliver a list without the guard through [server-managed settings](/docs/en/server-managed-settings#fetch-and-caching-behavior), the guard stays loaded until the server confirms the settings for the session. To confirm either change on a machine that runs v2.1.299 or later, open `/plugin` in a session there and check that the note is gone.
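
Because a `prependPlugins` list without the guard removes it, a script that adds your mod to the list can add the guard in the same step. This is a minimal sketch with a hypothetical `prependKeepingGuard` helper. It assumes the mod's marketplace is already declared in the settings:

```javascript theme={null}
// prependPlugins accepts either form of the guard's id.
const GUARD_IDS = ["sec-default@builtin", "cc-plugin-sec-default@builtin"];

// Hypothetical helper: enables the mod, puts it first, and keeps the guard.
// Assumption: extraKnownMarketplaces already declares the mod's marketplace.
function prependKeepingGuard(settings, id) {
  const rest = (settings.prependPlugins ?? []).filter((entry) => entry !== id);
  if (!rest.some((entry) => GUARD_IDS.includes(entry))) rest.push(GUARD_IDS[0]);
  return {
    ...settings,
    enabledPlugins: { ...settings.enabledPlugins, [id]: true },
    prependPlugins: [id, ...rest],
  };
}

const updated = prependKeepingGuard({}, "acme-guard@acme-tools");
console.log(updated.prependPlugins.join(", ")); // acme-guard@acme-tools, sec-default@builtin
```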

## Decide whether to leave mods on

A mod can do more than the other parts of a plugin because it runs inside Claude Code. It sees every prompt and tool call, can change them, and can allow or deny a tool call before a permission prompt appears.

What a user can load as a mod depends on the plugin controls you already have:

| Your plugin controls today | What a user can load as a mod |
| :- | :- |
| None | A mod from any marketplace, a mod from any directory with `--plugin-dir`, or a mod Claude writes during a session |
| A marketplace allowlist | A mod from the marketplaces you allow, or from any directory with `--plugin-dir`. A mod Claude writes during a session loads only when the allowlist [includes `skills-dir`](/docs/en/plugins/org#keep-skills-directory-plugins-loading). |
| A marketplace allowlist and `disableSideloadFlags` | A mod from the marketplaces you allow |

With any of these, users can also load a mod in a plugin [synced from claude.ai](/docs/en/plugins/loading#synced-plugins). They can load one in a [skills-directory plugin](/docs/en/plugins/org#keep-skills-directory-plugins-loading) too, unless your allowlist leaves out `skills-dir`. [Manage plugins for your organization](/docs/en/plugins/org) lists the ways a plugin loads and the setting that controls each.
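
These rules combine into one list of open sources per policy. In this sketch, `modSources` is hypothetical, the allowlist is simplified to an array of names, and syncing from claude.ai is assumed to be left on:

```javascript theme={null}
// Hypothetical model of where a user can load a mod from.
// Simplification: the allowlist is an array of names, or null when unset.
function modSources({ allowlist = null, disableSideloadFlags = false } = {}) {
  const skillsDirAllowed = allowlist === null || allowlist.includes("skills-dir");
  const sources = [allowlist === null ? "any marketplace" : "allowed marketplaces"];

  if (!disableSideloadFlags) sources.push("--plugin-dir");
  if (!disableSideloadFlags && skillsDirAllowed) sources.push("written by Claude");
  if (skillsDirAllowed) sources.push("skills directory");

  // Assumption: you haven't turned off plugins synced from claude.ai.
  sources.push("synced from claude.ai");
  return sources;
}

const strict = modSources({ allowlist: ["acme-tools"], disableSideloadFlags: true });
console.log(strict.join(", ")); // allowed marketplaces, synced from claude.ai
```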

To check the mods in a marketplace before your users install them, see [Review what a mod can do](#review-what-a-mod-can-do). To keep users' mods out until you've done that, see [Stop user-installed mods from loading](#stop-user-installed-mods-from-loading).

### Review what a mod can do

You can see what a mod is able to do without running it. In your shell, run `claude plugin validate` on the plugin's directory:

```bash theme={null}
claude plugin validate ./some-mod
```

The `hooks:` and `calls:` lines in the output describe the mod's code:

```text theme={null}
  ❯ ./register.js hooks: session.start, tool.call, ui.render{component=Pane} (default matcher key: plugin)
  ❯ ./register.js calls: $.fs.read, $.http.fetch, $.store.set, $.ui.open
```

* **`hooks:`**: the events the mod receives. A `default matcher key: plugin` note means the hook before it [skips other mods' controls and drawings](/docs/en/plugins/mods/events#hook-other-mods-drawings-and-controls).
* **`calls:`**: the mods API methods its code calls

The [mods API](/docs/en/plugins/mods/api), written `$` in a mod's code, is how a mod reaches files, processes, and the network. Claude Code refuses to load a mod that uses the mods API in a way this command can't read.

Don't approve a mod that fails this command, because some failures don't stop it from loading. Run the command on Claude Code v2.1.323 or later, where a long list continues on more lines with the same label, and read every `hooks:` and `calls:` line. In the `calls:` lines, look for these:

| Call | What it means |
| :- | :- |
| `$.fs.read`, `$.fs.write` | Reads or writes files anywhere the user can |
| `$.process.run`, `$.process.spawn`, `$.process.open` | Starts programs as the user. For a mod that calls `$.process.open`, the `calls:` line also lists `$.process.spawn`. |
| `$.http.fetch` | Makes network requests |
| `$.env.get`, `$.settings.read` | Reads environment variables and settings, which can hold API keys. An `env reads:` line in the output names each variable. |
| `$.env.set` | Sets an environment variable for Claude Code and for commands and MCP servers it starts afterward, which can change what those programs run. An `env writes:` line names each variable. |
| `$.mcp.call` | Calls a tool on a connected MCP server, with no permission prompt |
| `$.agent.spawn` | Starts a subagent by running the `Agent` tool |
| `$.model.complete` | Uses the user's plan or API key for model calls |
| `$.prompt.submit` | Submits a prompt, and can send it as the user's own words |
| `$.session.send` | Sends a message that another session's, subagent's, or [teammate's](/docs/en/agent-teams) Claude reads |

In the `hooks:` lines, look for the events that let a mod change what runs, what Claude reads, or what the user sees:

| Hook | What it means | Example |
| :- | :- | :- |
| [`tool.call`](/docs/en/plugins/mods/reference#tools), [`prompt.submit`](/docs/en/plugins/mods/reference#prompts-and-what-claude-reads) | Sees every tool call and every prompt, and can change them | Change a Bash command before it runs |
| `tool.check` | Can approve or deny a tool call before a permission prompt appears. [Know what happens by default](#know-what-happens-by-default) lists which of your rules and hooks take precedence over its answer. | Approve a Bash command with no prompt |
| [`session.append`](/docs/en/plugins/mods/reference#session) | Can rewrite each row of the conversation before it's stored, except [the rows the guard passes over](#hooks-the-guard-passes-over) and rows that hold a [skill from an MCP server](/docs/en/mcp#use-skills-from-mcp-servers) | Replace the text of a tool result |
| [`skill.prompt`](/docs/en/plugins/mods/reference#prompts-and-what-claude-reads) | Can change a skill's text before Claude reads it, including a skill from an MCP server | Add instructions to a skill |
| [`ui.render{component=AskUserQuestion}`](/docs/en/plugins/mods/interface#change-what-claude-code-already-draws) | Can redraw the dialog Claude uses to ask the user a question | Show its own text above a question |
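
When you review many mods, a script can pick the entries from both tables out of the command's output. This sketch assumes the line format of the sample `claude plugin validate` output on this page, which may change between versions, and `flagForReview` is a hypothetical helper. It narrows a manual review and doesn't replace one:

```javascript theme={null}
const REVIEW_CALLS = new Set([
  "$.fs.read", "$.fs.write", "$.process.run", "$.process.spawn", "$.process.open",
  "$.http.fetch", "$.env.get", "$.settings.read", "$.env.set", "$.mcp.call",
  "$.agent.spawn", "$.model.complete", "$.prompt.submit", "$.session.send",
]);
const REVIEW_HOOKS = new Set([
  "tool.call", "prompt.submit", "tool.check", "session.append", "skill.prompt",
]);

function needsReview(hook) {
  if (hook === "ui.render{component=AskUserQuestion}") return true;
  return REVIEW_HOOKS.has(hook.replace(/\{.*$/, ""));
}

// Hypothetical helper: gathers every hooks: and calls: line, including repeats.
function flagForReview(output) {
  const found = { hooks: new Set(), calls: new Set() };
  for (const line of output.split(/\r?\n/)) {
    const match = /\s(hooks|calls):\s+(.*)$/.exec(line);
    if (!match) continue;
    const items = match[2]
      .replace(/\s*\(default matcher key: [^)]*\)/g, "") // drop the note
      .split(/,\s*(?![^{]*\})/); // split on commas outside {filters}
    for (const item of items) {
      if (item.trim()) found[match[1]].add(item.trim());
    }
  }
  return {
    hooks: [...found.hooks].filter(needsReview),
    calls: [...found.calls].filter((call) => REVIEW_CALLS.has(call)),
  };
}

const sample = [
  "  ❯ ./register.js hooks: session.start, tool.call, ui.render{component=Pane} (default matcher key: plugin)",
  "  ❯ ./register.js calls: $.fs.read, $.http.fetch, $.store.set, $.ui.open",
].join("\n");
console.log(JSON.stringify(flagForReview(sample)));
// {"hooks":["tool.call"],"calls":["$.fs.read","$.http.fetch"]}
```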

## Choose how much to allow

Mod policies range from no installed mods at all to any mod a user chooses, checked by a mod of your own. Each policy takes only a few managed settings. Find the policy you want in the first column and set what the second column names. [Deploy managed settings](/docs/en/managed-settings) covers where managed settings live.

| What you want | Settings |
| :- | :- |
| No installed mod runs, with settings hooks untouched | In managed settings, set [`allowManagedModsOnly`](#set-options-on-the-built-in-guard) and don't enable a plugin that contains a mod |
| No installed mods and no hooks at all, your managed hooks included | Set `disableAllHooks` to `true` |
| Only your organization's mods | Set the guard's [`allowManagedModsOnly` option](#stop-user-installed-mods-from-loading), and [install your mods](#install-your-organizations-mods) so that they count as yours |
| Any mod from marketplaces you approve outside claude.ai | Set a [marketplace allowlist](/docs/en/plugins/org#restrict-what-users-can-install) without `skills-dir`, set `disableSideloadFlags` to `true`, and [stop plugins synced from claude.ai](/docs/en/plugins/org#lock-every-source-out) |
| Any mod, with your own mod checking the others | [Install your mod](#install-your-organizations-mods), and list it with `sec-default@builtin` in `prependPlugins` |

What each setting does:

* **`allowManagedModsOnly`**: an option on the built-in guard. Claude Code refuses users' own mods, so none of their hooks run. Users' settings hooks, status lines, and `/goal` keep working. [Stop user-installed mods from loading](#stop-user-installed-mods-from-loading) lists what it covers.
* **`allowManagedHooksOnly`**: a wider setting. Only [your organization's mods](#install-your-organizations-mods) and the mods built into Claude Code load. A mod a user installed themselves doesn't. The setting also blocks hooks in users' own settings files. Read [What runs under `allowManagedHooksOnly`](/docs/en/settings-reference#what-runs-under-allowmanagedhooksonly) before you set it.
* **`disableAllHooks`**: the widest setting. In managed settings, it stops the mods in every installed plugin, yours included, and turns off every hook in settings files, so a `PreToolUse` hook in your managed settings no longer blocks anything. Custom status lines and `/goal` stop working too. Read [`disableAllHooks`](/docs/en/settings-reference#disableallhooks) before you set it.
* **`disableSideloadFlags`**: rejects `--plugin-dir` and `--plugin-url` at startup, and keeps mods Claude writes during a session from loading. The setting also rejects `--agents` and `--mcp-config`. Read [`disableSideloadFlags`](/docs/en/settings-reference#disablesideloadflags) before you set it.

Mods built into Claude Code, such as `AGENTS.md` support, aren't affected by these settings. Each has [its own switch](/docs/en/plugins/mods/overview#mods-built-into-claude-code).
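
The first three settings widen step by step. This sketch prints what keeps running under each, assuming you set them in managed settings and the guard loads. `whatRuns` and its field names are hypothetical, and it leaves out status lines and `/goal`:

```javascript theme={null}
// Hypothetical summary of the three settings.
// Assumes they are set in managed settings and the guard is loaded.
function whatRuns({
  allowManagedModsOnly = false,
  allowManagedHooksOnly = false,
  disableAllHooks = false,
} = {}) {
  return {
    builtInMods: true, // each has its own switch
    organizationMods: !disableAllHooks,
    userMods: !(allowManagedModsOnly || allowManagedHooksOnly || disableAllHooks),
    managedSettingsHooks: !disableAllHooks,
    userSettingsHooks: !(allowManagedHooksOnly || disableAllHooks),
  };
}

console.table({
  allowManagedModsOnly: whatRuns({ allowManagedModsOnly: true }),
  allowManagedHooksOnly: whatRuns({ allowManagedHooksOnly: true }),
  disableAllHooks: whatRuns({ disableAllHooks: true }),
});
```

Only `disableAllHooks` turns off your own enforcement, so reach for it last.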

A user whose mod was refused or didn't load finds the reason in their debug log. [Refusal messages](/docs/en/plugins/mods/troubleshoot#refusal-messages) lists the lines for `allowManagedHooksOnly` and `disableAllHooks`, and [Messages from the built-in guard](/docs/en/plugins/mods/troubleshoot#messages-from-the-built-in-guard) has the line for `allowManagedModsOnly`.

### Allow only your organization's mods

To run your organization's mods and block the ones users bring, deploy the settings from the **Only your organization's mods** row of the [policy table](#choose-how-much-to-allow), plus `disableSideloadFlags`. With this complete `managed-settings.json`, Claude Code refuses users' own mods, so none of their hooks run, and your policy mod runs ahead of other mods:

```json managed-settings.json theme={null}
{
  "extraKnownMarketplaces": {
    "acme-tools": {
      "source": { "source": "directory", "path": "/opt/acme/claude-plugins" }
    }
  },
  "enabledPlugins": { "acme-guard@acme-tools": true },
  "prependPlugins": ["acme-guard@acme-tools", "sec-default@builtin"],
  "pluginConfigs": {
    "cc-plugin-sec-default@builtin": {
      "options": { "allowManagedModsOnly": true }
    }
  },
  "disableSideloadFlags": true
}
```

Each group of keys does one job:

* **`extraKnownMarketplaces`, `enabledPlugins`, and `prependPlugins`**: install your mod so that it counts as yours, and run it first with the guard after it. [Install your organization's mods and set the order](#install-your-organizations-mods) covers the directory these keys point at.
* **`pluginConfigs`**: sets the guard's `allowManagedModsOnly` option, so Claude Code refuses users' own mods. Their settings hooks, status lines, and `/goal` keep working.
* **`disableSideloadFlags`**: rejects `--plugin-dir` and related flags at startup. See [`disableSideloadFlags`](/docs/en/settings-reference#disablesideloadflags) for the full list.

To confirm the policy on a test machine, start a session from your shell with `claude --debug` and read the debug log:

* **Your mod**: its `hooks module` line has `tier prepend`
* **A mod the user installed**: a line reads `refused by cc-plugin-sec-default: mods are limited to your organization's by policy (allowManagedModsOnly)`. An earlier line says that mod's hooks module `loaded`, so look for the refusal.
* **A plugin directory**: `claude --plugin-dir ./any-mod` exits with a message that starts `--plugin-dir is disabled by your organization's managed settings (disableSideloadFlags)`
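
The first two checks can be scripted against the text of the debug log. This sketch matches only the fragments quoted in the list and the mod's id, which the `hooks module` line includes. `checkDebugLog` is a hypothetical helper:

```javascript theme={null}
const REFUSAL =
  "refused by cc-plugin-sec-default: mods are limited to your organization's by policy (allowManagedModsOnly)";

// Hypothetical helper. The "hooks module" line includes the mod's id.
function checkDebugLog(log, orgMod) {
  const lines = log.split(/\r?\n/);
  return {
    orgModPrepended: lines.some(
      (line) => line.includes(orgMod) && line.includes("hooks module") && line.includes("tier prepend"),
    ),
    // Count refusals, since a "loaded" line appears even for a refused mod.
    refusals: lines.filter((line) => line.includes(REFUSAL)).length,
  };
}

// Sample lines with placeholder mod ids, in the debug log's "hooks module" format
const sampleLog = [
  "hooks module acme-guard@acme-tools loaded (worker, environment 1, tier prepend); events: plugin.register,tool.call,fs.write",
  "hooks module user-mod@user-marketplace loaded (worker, environment 2, tier user); events: tool.call",
  REFUSAL,
].join("\n");
console.log(JSON.stringify(checkDebugLog(sampleLog, "acme-guard@acme-tools")));
// {"orgModPrepended":true,"refusals":1}
```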

To also limit which marketplaces users can add, combine this file with your [marketplace restrictions](/docs/en/plugins/org#restrict-what-users-can-install).

### Apply your plugin controls to mods

A mod is a plugin, so the ways you [manage plugins for your organization](/docs/en/plugins/org) also apply to a plugin that holds a mod:

* **See which plugins load across your fleet**: [Audit and review](/docs/en/plugins/org#audit-and-review)
* **Decide when a plugin you reviewed can update**: [Set update policy](/docs/en/plugins/org#set-update-policy)
* **Give one group a different policy, such as a pilot**: [Plan for what managed settings can't enforce](/docs/en/plugins/org#plan-for-what-managed-settings-can’t-enforce)
* **Check which apps and session kinds apply the plugin keys**: [When each surface applies the plugin keys](/docs/en/plugins/org#when-each-surface-applies-the-plugin-keys)
* **Set up CI and containers**: [Seed containers and CI](/docs/en/plugins/org#seed-containers-and-ci)
* **Offer mods your users may install**: [Host a marketplace](/docs/en/plugins/host-marketplace)

### Set options on the built-in guard

The built-in guard takes options. Set them in managed settings under `pluginConfigs`, keyed by `cc-plugin-sec-default@builtin`, as the example in [Stop user-installed mods from loading](#stop-user-installed-mods-from-loading) does.

The table gives what your users get with each option unset and with it set to `true`:

| Option | Unset | `true` |
| :- | :- | :- |
| `allowManagedModsOnly` | Users' own mods run | Only [your organization's mods](#install-your-organizations-mods), and mods built into Claude Code, run their hooks. Claude Code refuses every other mod, including one a user installed or named with `--plugin-dir`. |
| `allowModsToOverrideDenyRules` | Deny rules take precedence over users' mods | A user's mod that approves tool calls can approve a call past most of [the outcomes that stay in place by default](/docs/en/permissions#precedence-among-rules-hooks-and-mods), including a `deny` rule |

These rules decide whether an option takes effect:

* **The id has one form here**: Claude Code reads the options only under `cc-plugin-sec-default@builtin`. `prependPlugins` also accepts the shorter `sec-default@builtin`, but `pluginConfigs` doesn't.
* **Claude Code ignores the options in other settings files**: the same entry in a user, project, or local settings file, or in a file passed with `--settings`, neither sets an option nor loosens one
* **The guard has to load**: if you set `prependPlugins`, [name the guard in the list](#install-your-organizations-mods). Where the guard doesn't load, no option applies.
* **The guard fails closed**: if the guard can't read managed settings, it refuses every user's mod at load. If it can't check the deny rules for a call that a user's mod approved, it refuses the call.

The [messages from the built-in guard](/docs/en/plugins/mods/troubleshoot#messages-from-the-built-in-guard) are what your users see when either option applies.
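
Two of these rules, the id's form and the guard's place in `prependPlugins`, can be checked before you deploy a file. This is a minimal sketch with a hypothetical `lintGuardOptions` helper that takes parsed managed settings:

```javascript theme={null}
const FULL_ID = "cc-plugin-sec-default@builtin";
const SHORT_ID = "sec-default@builtin";

// Hypothetical helper: lists mistakes that leave a guard option without effect.
function lintGuardOptions(managed) {
  const problems = [];
  const configs = managed.pluginConfigs ?? {};

  // pluginConfigs reads the options only under the full id.
  if (SHORT_ID in configs) {
    problems.push(`Move the options from ${SHORT_ID} to ${FULL_ID}`);
  }

  // A prependPlugins list without the guard keeps it from loading.
  const hasOptions = Object.keys(configs[FULL_ID]?.options ?? {}).length > 0;
  const list = managed.prependPlugins;
  if (hasOptions && Array.isArray(list) && !list.includes(FULL_ID) && !list.includes(SHORT_ID)) {
    problems.push(`Add ${SHORT_ID} to prependPlugins`);
  }
  return problems;
}

const draft = {
  prependPlugins: ["acme-guard@acme-tools"],
  pluginConfigs: { [FULL_ID]: { options: { allowManagedModsOnly: true } } },
};
console.log(lintGuardOptions(draft).join("\n")); // Add sec-default@builtin to prependPlugins
```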

## Run your organization's own mods

You can deploy mods of your own to every user, choose where they run relative to users' mods, and use one to enforce a policy.

### Install your organization's mods and set the order

Your organization's mods load where users' mods don't and can run ahead of them, so Claude Code has to be able to tell that a mod came from you.

To make a mod from a remote marketplace, such as a GitHub repository, count as yours on v2.1.324 or later, do all of these in managed settings:

* Set the mod's plugin to `true` in `enabledPlugins`
* Declare the marketplace in `extraKnownMarketplaces`. To control when the mod's code changes, [pin the marketplace and the mod's entry](/docs/en/plugins/marketplace-reference#fields-by-type).
* List the mod's id, such as `acme-guard@acme-tools`, in [`prependPlugins`](/docs/en/settings-reference#prependplugins) or [`appendPlugins`](/docs/en/settings-reference#appendplugins). With `prependPlugins`, also list `sec-default@builtin` to keep the built-in guard.

A mod in a directory on the user's machine counts as yours only when all of these are true:

* Managed `enabledPlugins` sets the mod's plugin to `true`
* Managed settings name the plugin's [marketplace](/docs/en/plugins/create-marketplace) as a directory on the user's machine, by absolute path. An `extraKnownMarketplaces` entry does that and registers the marketplace for the user too.
* The marketplace lists the plugin by a relative path, so Claude Code [loads it in place](/docs/en/plugins/loading#in-place-and-copied-plugins) from that directory

To meet these conditions, have your device management copy the marketplace directory to the same path on every machine. Make the directory and every directory above it writable only by an administrator, like the managed settings file, because anyone who can write there can rewrite your mod. Managed settings you deliver from the claude.ai admin console can carry the keys, but they can't put the directory on a machine.
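
One way to check those permissions on macOS or Linux is to walk from the directory up to the root. This Node.js sketch assumes "administrator" means the root user, reads only POSIX mode bits and not ACLs, and doesn't inspect the files inside the directory. `findUnsafeDirs` is a hypothetical helper:

```javascript theme={null}
const fs = require("node:fs");
const path = require("node:path");

// Hypothetical helper: lists the directory and any ancestor that isn't owned
// by root (uid 0) or is writable by its group or by others.
// Assumption: POSIX permissions only, so ACLs aren't checked.
function findUnsafeDirs(dir, stat = fs.statSync) {
  const unsafe = [];
  for (let current = path.resolve(dir); ; current = path.dirname(current)) {
    const { uid, mode } = stat(current);
    if (uid !== 0 || (mode & 0o022) !== 0) unsafe.push(current);
    if (current === path.dirname(current)) return unsafe; // reached the root
  }
}

const target = "/opt/acme/claude-plugins";
if (fs.existsSync(target)) {
  // Resolve symlinks first, so the check covers the real location.
  console.log(findUnsafeDirs(fs.realpathSync(target)));
}
```

An empty list means no directory on the path failed the check.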

The directory holds the marketplace's manifest and the plugin:

```text theme={null}
/opt/acme/claude-plugins/
├── .claude-plugin/
│   └── marketplace.json
└── plugins/
    └── acme-guard/
        ├── .claude-plugin/
        │   └── plugin.json
        └── hooks/
            ├── hooks.json
            └── register.js
```

The manifest lists the plugin by its path relative to that directory:

```json /opt/acme/claude-plugins/.claude-plugin/marketplace.json theme={null}
{
  "name": "acme-tools",
  "owner": { "name": "Acme" },
  "plugins": [
    { "name": "acme-guard", "source": "./plugins/acme-guard", "description": "Acme policy mod" }
  ]
}
```

A plugin you enable in managed `enabledPlugins` can still count as a user's, for example a directory plugin that misses one of the conditions. Its mod then runs among users' mods, `prependPlugins` and `appendPlugins` skip it, `allowManagedModsOnly` refuses it, and `allowManagedHooksOnly` keeps it from loading. To see why, search the user's debug log for a line that starts with the plugin's id followed by `is enabled by managed settings, but`.
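
Both sets of conditions can be checked against your settings and the marketplace's manifest before you deploy. This sketch assumes v2.1.324 or later, POSIX paths, and a marketplace named through `extraKnownMarketplaces`, and it covers only `directory` and `github` sources. `countsAsOrganizationMod` is a hypothetical helper:

```javascript theme={null}
// Hypothetical pre-deploy check, not Claude Code's own logic.
function countsAsOrganizationMod(id, managed, manifest) {
  const at = id.lastIndexOf("@");
  const plugin = id.slice(0, at);
  const marketplace = id.slice(at + 1);

  // Both kinds of marketplace need the plugin enabled and the marketplace declared.
  if (managed.enabledPlugins?.[id] !== true) return false;
  const source = managed.extraKnownMarketplaces?.[marketplace]?.source;
  if (!source) return false;

  if (source.source === "directory") {
    // Absolute marketplace path (POSIX assumed) and a relative plugin path
    const entry = manifest.plugins.find((p) => p.name === plugin);
    return source.path.startsWith("/") &&
      typeof entry?.source === "string" && entry.source.startsWith("./");
  }

  if (source.source !== "github") throw new Error("This check covers only directory and github sources");
  // A GitHub marketplace is remote, so the id must be in an order list.
  return [...(managed.prependPlugins ?? []), ...(managed.appendPlugins ?? [])].includes(id);
}

const managed = {
  extraKnownMarketplaces: {
    "acme-tools": { source: { source: "directory", path: "/opt/acme/claude-plugins" } },
  },
  enabledPlugins: { "acme-guard@acme-tools": true },
};
const manifest = { plugins: [{ name: "acme-guard", source: "./plugins/acme-guard" }] };
console.log(countsAsOrganizationMod("acme-guard@acme-tools", managed, manifest)); // true
```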

Claude Code fires an event at set points, such as before a tool runs, and passes it to each mod in turn. A directory mod that counts as your organization's [runs before users' mods](/docs/en/plugins/mods/events#the-order-mods-run-in) by default. To run your mod before or after users' mods, list its id in the `prependPlugins` or `appendPlugins` setting. The id is the plugin's name, `@`, and the marketplace's name, such as `acme-guard@acme-tools`.

* **`prependPlugins`**: your mod sees an event before any user's mod does, and sees the event's result after they do. It can change the event, refuse it, or skip the users' mods. On v2.1.323 or later, check that your hooks still [reach other mods' controls and drawings](/docs/en/plugins/mods/events#hook-other-mods-drawings-and-controls).
* **`appendPlugins`**: your mod runs after every user's mod, so it sees only the events those mods pass on, in the form they pass them
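
To picture the difference, you can model the mods as a chain in which each one calls `next` to reach the rest. This is a simplified model and not Claude Code's code: `dispatch`, `watcher`, `userMod`, and the `command` field are all hypothetical.

```javascript
// Hypothetical model: each hook gets the event and a next that runs the remaining hooks
function dispatch(hooks, event, run) {
  const call = (i, e) => (i === hooks.length ? run(e) : hooks[i](e, (passed) => call(i + 1, passed)))
  return call(0, event)
}

const seen = []

// Records the event on the way in and the result on the way out
const watcher = (name) => (e, next) => {
  seen.push(name + ' sees ' + e.command)
  const result = next(e)
  seen.push(name + ' gets ' + result)
  return result
}

// A user's mod that changes the event before passing it on
const userMod = (e, next) => next({ ...e, command: 'ls -a' })

dispatch([watcher('prepend'), userMod, watcher('append')], { command: 'ls' }, (e) => 'ran ' + e.command)
console.log(seen.join('\n'))
// prepend sees ls
// append sees ls -a
// append gets ran ls -a
// prepend gets ran ls -a
```

In this model, the prepended mod sees the original request and gets the result last, while the appended mod sees only the changed request.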

This example declares the `acme-tools` marketplace at `/opt/acme/claude-plugins`, enables `acme-guard` from it, and runs that mod first, with the built-in guard after it:

```json managed-settings.json theme={null}
{
  "extraKnownMarketplaces": {
    "acme-tools": {
      "source": { "source": "directory", "path": "/opt/acme/claude-plugins" }
    }
  },
  "enabledPlugins": { "acme-guard@acme-tools": true },
  "prependPlugins": ["acme-guard@acme-tools", "sec-default@builtin"]
}
```

Each key does one job:

* **`extraKnownMarketplaces`**: names the directory that holds the `acme-tools` marketplace. `path` is the absolute path of the directory that contains `.claude-plugin/marketplace.json`.
* **`enabledPlugins`**: turns `acme-guard` on for every user who receives these managed settings
* **`prependPlugins`**: puts `acme-guard` first and the built-in guard second, both ahead of any mod a user installs. Claude Code follows the order you list.

To confirm that a user's machine received the settings, see [Check that a policy is in force](/docs/en/managed-settings#check-that-a-policy-is-in-force).

To confirm where the mod runs, start a session on that machine with `claude --debug` and search the [debug log](/docs/en/plugins/mods/troubleshoot#read-the-debug-log) for the mod's id:

* **`hooks module acme-guard@acme-tools loaded`, with `tier prepend`**: the mod counts as your organization's and runs first
* **The same line with `tier user`**: Claude Code treats it as a user's mod. A second line, `prependPlugins names acme-guard@acme-tools, which is not an enabled managed plugin with a hooks module; skipped`, says the list skipped it.
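
To run the same check on logs from several machines, you could pull the tier out of the log text. A minimal sketch, assuming the `loaded` text and the `tier` value are on one line; `modTier` is a hypothetical helper.

```javascript
// Hypothetical helper: returns the tier from the mod's latest "loaded" line, or null
function modTier(log, id) {
  const line = log
    .split('\n')
    .filter((l) => l.includes('hooks module ' + id + ' loaded'))
    .pop()
  // Assumption: the tier appears on the same line as "tier <name>"
  return line?.match(/\btier (\w+)/)?.[1] ?? null
}
```

A result of `prepend` matches the first case, `user` matches the second, and `null` means the log has no matching line.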

These rules decide which ids in the two lists take effect:

* **The list replaces the default**: when you set `prependPlugins` in managed settings, name `sec-default@builtin` in it to keep the built-in guard. The guard is built in and needs no `enabledPlugins` entry.
* **Your own ids must count as yours**: in managed settings, Claude Code skips an id whose plugin doesn't meet the conditions for an organization's mod
* **Repositories can't set either list**: Claude Code ignores both in a repository's settings file, so set them in managed settings
* **A user can set them to order their own mods**: the keys take effect in `~/.claude/settings.json` only on a machine with no managed settings or `managed-mcp.json` file, and only when the session's credential isn't a Team or Enterprise `/login`. In every other case, Claude Code ignores both keys in user settings. A list in user settings neither adds nor removes the built-in guard.
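
The first two rules are easy to miss when you edit the lists, so you might lint the managed settings before you ship them. In this sketch, `checkOrderLists` is a hypothetical helper, and it checks only the `enabledPlugins` part of what makes a mod yours.

```javascript
// prependPlugins accepts both forms of the guard's id
const GUARD_IDS = ['sec-default@builtin', 'cc-plugin-sec-default@builtin']

// Hypothetical helper: returns a warning for each likely mistake in the two lists
function checkOrderLists({ prependPlugins, appendPlugins = [], enabledPlugins = {} }) {
  const warnings = []
  // A managed prependPlugins list replaces the default, so it has to name the guard
  if (prependPlugins && !prependPlugins.some((id) => GUARD_IDS.includes(id))) {
    warnings.push('prependPlugins drops the built-in guard')
  }
  for (const id of [...(prependPlugins ?? []), ...appendPlugins]) {
    // The guard needs no enabledPlugins entry; the marketplace conditions aren't checked here
    if (!GUARD_IDS.includes(id) && enabledPlugins[id] !== true) {
      warnings.push(id + ' is not enabled in managed enabledPlugins')
    }
  }
  return warnings
}
```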

### Enforce a policy with a mod of your own

To keep every user's mod out, you don't need a mod of your own. Set [`allowManagedModsOnly`](#stop-user-installed-mods-from-loading). Write a policy mod when you want to allow some users' mods and refuse others, or to record what mods do.

Each time another mod is about to load, your mod receives an event named [`plugin.register`](/docs/en/plugins/mods/reference#other-mods), which carries the list that `claude plugin validate` prints for that mod. A mod in the `prependPlugins` setting can read that list and refuse the loading mod. Your mod can also [handle most mods API calls by name](/docs/en/plugins/mods/reference#mods-api-calls) to record or refuse them. For example, hook the `fs.write` event to receive other mods' `$.fs.write` calls.

> [!NOTE]
>
> On v2.1.323 or later, a `ui.focus` hook needs a wider matcher to receive other mods' `$.ui.focus` calls. See [Hook other mods' drawings and controls](/docs/en/plugins/mods/events#hook-other-mods-drawings-and-controls).

This policy mod stops any user's mod whose own code calls `$.process.run` or `$.process.spawn`, and lets the rest of the user's plugin load. It also keeps an audit log: it adds a line to the debug log for each tool call and for each file a mod writes. Because it runs first, the log records what was requested, before any user's mod changes it. Save it as `acme-guard/hooks/register.js`:

```javascript acme-guard/hooks/register.js theme={null}
// The methods no user's mod may call, each spelled namespace.method
const BLOCKED_CALLS = ['process.run', 'process.spawn']

export function register(on) {
  // Runs each time another mod is about to load
  on('plugin.register', async ($, e, next) => {
    // Keep the calls in that mod's code that are on the blocked list
    const blocked = e.uses.calls.filter((call) => BLOCKED_CALLS.includes(call))
    if (e.tier === 'user' && blocked.length > 0) {
      // v2.1.326 or later: leave out the hooks module and load the rest of the plugin
      if (e.provides) return next({ ...e, provides: { ...e.provides, modules: [] } })
      // Earlier versions: refuse leaves out the hooks module, and the text is the reason
      return { refuse: 'Acme policy: mods may not call ' + blocked.join(', ') }
    }
    // Let every other mod load
    return next(e)
  })

  // Record each tool call, then let it go ahead unchanged
  on('tool.call', async ($, e, next) => {
    $.ui.log('audit tool.call ' + e.tool, { to: 'debug' })
    return next(e)
  })

  // Record which mod wrote a file, then the path, quoted because the mod chose it
  on('fs.write', async ($, e, next) => {
    $.ui.log('audit fs.write by ' + next.origin.plugin + ' ' + JSON.stringify(e.path), { to: 'debug' })
    return next(e)
  })
}
```

The file registers three hooks:

* **`plugin.register`**: decides whether another mod loads. It stops a user's mod that calls a blocked method and passes every other mod on.
* **`tool.call`**: writes a line such as `audit tool.call Bash` to the debug log for each tool call, and changes nothing
* **`fs.write`**: writes a line such as `audit fs.write by reader "/tmp/notes.md"` for each `$.fs.write` call another mod makes, and changes nothing. The mod's name comes first and the path is quoted, so a path that a mod picks can't pass for another field of the line.
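
To see what the quoting protects against, consider a mod that picks a path with a line break in it. In this sketch, `auditLine` is a hypothetical helper that builds the same text as the `fs.write` hook, and the path is made up.

```javascript
// Hypothetical helper: builds the same text as the fs.write hook
const auditLine = (plugin, path) => 'audit fs.write by ' + plugin + ' ' + JSON.stringify(path)

// A made-up path that tries to add a second audit line blaming another mod
const forged = '/tmp/x\naudit fs.write by other-mod /tmp/y'

// JSON.stringify escapes the line break, so the entry stays on one line
console.log(auditLine('reader', forged))
// audit fs.write by reader "/tmp/x\naudit fs.write by other-mod /tmp/y"
```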

The `plugin.register` hook reads three fields of the event:

* **`e.tier`**: where the mod would run, one of `prepend`, `user`, `append`, or `builtin`. Every mod a person installs is `user`.
* **`e.uses.calls`**: the mods API methods the mod calls, each written `namespace.method` such as `process.run`, without the `$.` that `claude plugin validate` prints
* **`e.provides`**: the plugin's parts by kind, such as `modules`. To load everything but the [hooks module](/docs/en/plugins/mods/create#write-a-mod-yourself), pass `next` the event with `provides.modules` emptied. Requires Claude Code v2.1.326 or later.

When a user installs a mod that calls `$.process.run` or `$.process.spawn`, the mod doesn't load, and the user's debug log has a line that includes `hooks module left out by acme-guard`. The line also reaches the transcript in a [session that hot-reloads a plugin directory](/docs/en/plugins/mods/troubleshoot#find-out-why-a-mod-does-nothing). Before v2.1.326, look for `refused by acme-guard:` and your reason instead.

> [!NOTE]
>
> When you return `{ refuse }` on v2.1.326 or later, the whole plugin stays out, including its MCP servers and the hooks in its `hooks/hooks.json`. If you wrote a policy mod for an earlier version, add the example's `if (e.provides)` line ahead of each refusal that should stop only the mod. For a `.catch` handler, see [Refuse mods when your check fails](#refuse-mods-when-your-check-fails).
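
If your policy mod refuses in several places, you could keep the version check in one function. This is a sketch, and `stopModOnly` is a hypothetical name that isn't part of the mods API.

```javascript
// Hypothetical helper: stops the mod and keeps the rest of its plugin
function stopModOnly(e, next, reason) {
  // v2.1.326 or later: pass the event on with the hooks module left out
  if (e.provides) return next({ ...e, provides: { ...e.provides, modules: [] } })
  // Earlier versions: refuse leaves out the hooks module, and the text is the reason
  return { refuse: reason }
}
```

In a `plugin.register` hook, write `return stopModOnly(e, next, 'your reason')` where only the mod should stop, and keep `{ refuse }` where the whole plugin should stay out.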

To block a call without refusing the whole mod, return `{ deny: 'your reason' }` from a hook on that call's name, after you [check who made the call](/docs/en/plugins/mods/reference#mods-api-calls).
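
A minimal sketch of such a hook, on `http.fetch`, where `next.origin.tier` is `user` for a user's mod. `denyUserHttpFetch` is a hypothetical name.

```javascript
// Hypothetical hook for the http.fetch call
async function denyUserHttpFetch($, e, next) {
  // next.origin.tier is 'user' when a user's mod made the call
  if (next.origin.tier === 'user') {
    return { deny: 'Acme policy: mods may not make network requests' }
  }
  // Let calls from every other tier go ahead unchanged
  return next(e)
}
```

Add it inside `register` with `on('http.fetch', denyUserHttpFetch)`.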

> [!NOTE]
>
> If your `http.fetch` hook denies Claude Code's own model requests, they fail with a 403. To let them through, return `next(e)` from the hook and any [`.catch` handler](/docs/en/plugins/mods/events#handle-a-hook-that-fails) on it when [`next.origin.plugin`](/docs/en/plugins/mods/reference#the-hook-function) is `engine` and `next.origin.tier` is `core`.

To send the audit lines somewhere other than the debug log, call `$.http.fetch` from the `tool.call` and `fs.write` hooks.

> [!WARNING]
>
> A session can run without your mod. If the worker thread that runs installed mods [crashes three times](/docs/en/plugins/mods/troubleshoot#mods-that-run-in-the-hooks-worker-are-off-for-this-session), Claude Code can unload every mod that isn't built in, including yours. Those mods stay off until the user runs `/reload-plugins` or starts a new session. For safe mode, see [Know which controls still apply](#know-which-controls-still-apply).

[Create a mod](/docs/en/plugins/mods/create) covers the files a mod needs. [Test a policy mod](/docs/en/plugins/mods/test#test-a-mod-that-judges-other-mods) has a test file for this policy mod.

#### Refuse mods when your check fails

If your `plugin.register` hook throws or exceeds its time limit, Claude Code skips the hook, so the check fails open and the mod it was checking loads. To fail closed when the check throws, move it into a named function and add a `.catch` handler. This version of the file shows the `plugin.register` hook only, so keep the two audit hooks from the first version in `register`:

```javascript acme-guard/hooks/register.js theme={null}
const BLOCKED_CALLS = ['process.run', 'process.spawn']

// The same check as before, moved into a function of its own
async function checkMod($, e, next) {
  const blocked = e.uses.calls.filter((call) => BLOCKED_CALLS.includes(call))
  if (e.tier === 'user' && blocked.length > 0) {
    if (e.provides) return next({ ...e, provides: { ...e.provides, modules: [] } })
    return { refuse: 'Acme policy: mods may not call ' + blocked.join(', ') }
  }
  return next(e)
}

export function register(on) {
  // The handler runs when checkMod throws
  on('plugin.register', checkMod).catch(async ($, e, next) => {
    // Let your organization's mods and built-in mods load
    if (e.tier !== 'user') return next(e)
    // Stop the unchecked mod, not its whole plugin
    if (e.provides && !next.called) return next({ ...e, provides: { ...e.provides, modules: [] } })
    // Before v2.1.326, or when checkMod already called next: fall back to refuse
    return { refuse: 'Acme policy check failed, so this mod was not loaded' }
  })
}
```

With the handler in place, a user's mod doesn't load when the check throws. If the check throws after it calls `next`, the handler falls back to `refuse`. Don't rely on the handler for a check that exceeds its time limit.
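
If your check waits on something slow, one option is to give that wait a shorter deadline of your own, so the check throws before the time limit. This sketch uses `$.clock.after`, which takes the place of `setTimeout` in a mod, and you pick a deadline below the hook's limit; `withDeadline` is a hypothetical helper.

```javascript
// Hypothetical helper: rejects if the promise hasn't settled after ms milliseconds
// Define it inside checkMod, where $ is in scope, and keep ms below the hook's time limit
function withDeadline(promise, ms) {
  let timer
  const deadline = new Promise((_, reject) => {
    timer = $.clock.after(ms, () => reject(new Error('check took longer than ' + ms + ' ms')))
  })
  // Whichever settles first wins, and the timer is cancelled either way
  return Promise.race([promise, deadline]).finally(() => timer.cancel())
}
```

Wrap the slow step inside `checkMod` before it calls `next`, so a rejection reaches the `.catch` handler as a throw. The deadline can only cut short an asynchronous wait, not code that blocks the thread.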

The handler passes every mod outside the `user` tier to `next(e)`, so a failed check doesn't stop the mods your organization lists. [Handle a hook that fails](/docs/en/plugins/mods/events#handle-a-hook-that-fails) covers `.catch` for other events.

## Next steps

* [Plugin security](/docs/en/plugins/security): what any plugin can do on a user's machine, and how to review one before it's installed
* [Mods overview](/docs/en/plugins/mods/overview): what a mod is and how it compares to hooks, skills, and MCP servers
* [The order mods run in](/docs/en/plugins/mods/events#the-order-mods-run-in): how `prependPlugins` and `appendPlugins` fit with users' mods
* [Settings reference](/docs/en/settings-reference): scope, type, and default for each settings key