# Use the mods API
Source: https://code.claude.com/docs/en/plugins/mods/api

Call the mods API from a Claude Code mod to add commands and tools, call a model, run work on a timer, message other sessions, and reach files and the network.

The mods API is the set of methods a mod calls to act: add commands and tools, call a model, run work between events, and reach the file system, processes, and the network. Every hook receives it as its first argument, `$`, with the methods grouped in namespaces such as `$.ui` and `$.fs`. [Events](/docs/en/plugins/mods/events) decide when a hook runs, and the mods API is what the hook calls once it does.

Build your [first mod](/docs/en/plugins/mods/create) before you start here. For the full list of methods, see the [type declarations](/docs/en/plugins/mods/reference#look-up).

## Add a command or a tool

A mod can add a command for the user to run and a tool for Claude to call. Register both in a `session.start` hook. Claude Code waits for that hook before the first prompt, so what you register is available from the first turn.

### Add a command

A command is for the user. Register it, then handle [`command.run`](/docs/en/plugins/mods/reference#commands-and-configuration) for its name. This example adds a `/standup` command that takes an optional number of days:

```javascript theme={null}
on('session.start', async ($, e, next) => {
  // Add /standup to the command list, with the description the user sees there
  await $.command.register({ name: 'standup', description: 'Summarize what changed today', argumentHint: '[days]' })
  return next(e)
})

// The matcher limits the hook to /standup, so other commands don't reach it
on('command.run', { command: 'standup' }, async ($, e) => {
  // e.args is the text typed after the command name, or an empty string
  return { text: 'Summary for the last ' + (e.args || '1') + ' day(s): ...' }
})
```

After the session starts, `/standup` appears with its description in the list you see when you type `/`. The `argumentHint` shows in the prompt after you type the command and a space, as in `/standup [days]`. When you run `/standup 3`, the second hook returns `Summary for the last 3 day(s): ...`, and the transcript shows that text after the plugin's name. The hook never calls `next`, because the command has no behavior other than yours.

The `text` you return prints in the transcript and Claude reads it, unless you [hide it from Claude](#hide-command-text-from-claude). To print nothing, as a command that only opens a [pane](/docs/en/plugins/mods/interface#pick-where-to-draw) does, return `{}`. To let the command run while Claude is working, add `immediate: true` to the registration.

Pick a name that no built-in command uses. Type `/` in a session to see them. `$.command.register` throws for a taken name, with a message such as `"/focus" refused: it is the built-in /focus`. A hook that throws is skipped, so the rest of your `session.start` hook doesn't run either. Register commands last in that hook, or wrap the call in `try` and `catch`.
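
This sketch takes the `try` and `catch` approach for several commands at once, so one taken name doesn't stop the rest. `registerSafely` is a hypothetical helper of your own, declared above [`register`](/docs/en/plugins/mods/reference#files), and logging the skipped name with `$.ui.log` is one possible choice:

```javascript
// registerSafely is a hypothetical helper name, not part of the mods API
async function registerSafely($, commands) {
  const registered = []
  for (const command of commands) {
    try {
      await $.command.register(command)
      registered.push(command.name)
    } catch (error) {
      // A taken name throws, so log it and move on to the next command
      $.ui.log('Skipped /' + command.name + ': ' + String(error?.message ?? error))
    }
  }
  // The names that registered without an error
  return registered
}
```

In your `session.start` hook, call `await registerSafely($, commands)` with an array of registrations, then return `next(e)`.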

#### Hide command text from Claude

To print a command's text without Claude reading it, return `{ text, isTextDisplayOnly: true }` from a hook that doesn't call [`next`](/docs/en/plugins/mods/reference#the-hook-function), and leave `immediate` off the registration. If either condition isn't met, or on a version earlier than v2.1.326, Claude can read the text.
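
As a minimal sketch, a hypothetical `/now` command could print the current time for the user only. The `nowResult` helper is your own:

```javascript
// nowResult is a hypothetical helper for a hypothetical /now command
async function nowResult($) {
  // $.clock.now() gives the time in milliseconds
  const ms = await $.clock.now()
  // The flag asks Claude Code to show the text without giving it to Claude
  return { text: 'Time in milliseconds: ' + ms, isTextDisplayOnly: true }
}
```

Declare the helper above `register`, and return its result with `on('command.run', { command: 'now' }, ($, e) => nowResult($))`, which never calls `next`.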

#### Set the exit code of a non-interactive run

To set the exit code when you run `claude -p "/standup"` in your shell, return an `exitCode` field from the `command.run` hook, as an integer from 0 to 255. Make the command the whole prompt, and return from the hook without calling [`next`](/docs/en/plugins/mods/reference#the-hook-function). If you pass [`--output-format stream-json`](/docs/en/cli-reference#cli-flags), Claude Code ignores the field.
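
This sketch builds a `/standup` result that fails the run when the argument isn't a valid number of days. The `standupResult` helper and the choice of `2` as the failure code are assumptions made for illustration:

```javascript
// standupResult is a hypothetical helper that builds the hook's return value
function standupResult(args) {
  // An empty argument string falls back to one day
  const days = Number(args || '1')
  if (!Number.isInteger(days) || days < 1) {
    // Assumption: 2 is this example's own code for bad input
    return { text: 'Expected a whole number of days, got: ' + args, exitCode: 2 }
  }
  return { text: 'Summary for the last ' + days + ' day(s): ...', exitCode: 0 }
}
```

With `on('command.run', { command: 'standup' }, ($, e) => standupResult(e.args))`, a shell script can branch on the exit status of `claude -p "/standup abc"`.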

### Add a tool

A tool is for Claude. Register it with a name, a description Claude reads, and a JSON Schema for its input. Claude sees it under a longer name made of `mcp__`, your plugin's name, two underscores, and the name you registered. You handle its calls in a [`tool.call`](/docs/en/plugins/mods/events#guard-or-change-a-tool-call) hook filtered to that full name. This example, from a plugin named `my-mod`, registers `ticket`, so the full name is `mcp__my-mod__ticket`. It gives Claude a tool that looks up a ticket in an issue tracker:

```javascript theme={null}
on('session.start', async ($, e, next) => {
  await $.tool.register({
    name: 'ticket',
    // Claude decides when to call the tool from this description
    description: 'Look up a ticket by its id and return its title and status',
    // The arguments Claude has to send: one required string named id
    inputSchema: { type: 'object', properties: { id: { type: 'string' } }, required: ['id'] },
  })
  return next(e)
})

// The full tool name is mcp__, the plugin's name, and the registered name
on('tool.call', { tool: 'mcp__my-mod__ticket' }, async ($, e) => {
  // The tool's arguments are fields of e, so the id is e.id
  const response = await $.http.fetch('https://tickets.example.com/api/' + encodeURIComponent(e.id))
  // Return a result either way, so Claude learns when the lookup failed
  return { result: response.ok ? response.text : 'Lookup failed with status ' + response.status }
})
```

When you ask about a ticket, Claude can call `mcp__my-mod__ticket` with its id. The second hook fetches the ticket and returns the response body, which Claude reads as the tool's result. When the server answers with an error status, Claude reads `Lookup failed with status` and the number.

> [!TIP]
>
> When [MCP tool search](/docs/en/mcp#scale-with-mcp-tool-search) defers a registered tool, Claude sees its name but not its description until it searches for it. If Claude should consider the tool on every turn, add [`isDeferred: false`](/docs/en/plugins/mods/reference#tools) to the registration to [load the full tool upfront](/docs/en/mcp#exempt-a-server-from-deferral). The field requires Claude Code v2.1.293 or later, and earlier versions ignore it.
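
A sketch of the `ticket` registration with that field added, wrapped in a hypothetical `registerTicketTool` helper declared above `register`:

```javascript
// registerTicketTool is a hypothetical helper name, not part of the mods API
async function registerTicketTool($) {
  await $.tool.register({
    name: 'ticket',
    description: 'Look up a ticket by its id and return its title and status',
    inputSchema: { type: 'object', properties: { id: { type: 'string' } }, required: ['id'] },
    // Load the full tool upfront; versions before v2.1.293 ignore this field
    isDeferred: false,
  })
}
```

Call `await registerTicketTool($)` from `session.start` before returning `next(e)`.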

## Call a model

A mod can send its own requests to a model for a small job such as classifying or summarizing text. `$.model.complete` sends your prompt on its own, and `$.model.fork({ prompt })` sends the current conversation with your prompt at the end.

This table compares what each request contains when you pass `$.model.complete` a text `prompt` without the [`tools` or `from` option](/docs/en/plugins/mods/create#get-the-types-for-your-build):

| In the request | `$.model.complete` | `$.model.fork` |
| :- | :- | :- |
| Model | The `model` you pass | The session's model |
| System prompt | A short [attribution block](/docs/en/llm-gateway-protocol#system-prompt-attribution-block), then your `system` if you pass one | The session's system prompt |
| Messages | One user message, your `prompt` | The conversation so far, then your `prompt` as a user message |
| CLAUDE.md and other project context | Not included | Included, as in the conversation's last request |
| Tools | None | Claude's tools, which the model can't call |

A fork repeats the conversation's last request, so the Claude API serves most of it from the [prompt cache](/docs/en/prompt-caching) while the conversation is still cached.

Both calls use the session's credentials, so they bill to the user's plan, API key, or cloud provider. [The types for your build](/docs/en/plugins/mods/create#get-the-types-for-your-build) document every `$.model` method.

### Send one prompt

Pass `model` and `prompt` to `$.model.complete`. `prompt` becomes the user message. To give the model instructions, such as a role or an output format, also pass `system`, which becomes the system prompt.

This hook answers a `/triage` command, [registered as a command](#add-a-command), by asking a small model to label the text typed after it:

```javascript theme={null}
on('command.run', { command: 'triage' }, async ($, e) => {
  const r = await $.model.complete({
    model: 'haiku',
    // The system prompt sets the job, and the prompt carries the text to label
    system: 'Reply with one word: bug, feature, or question.',
    prompt: e.args,
    // One word needs few tokens, and the call gives up after 15 seconds
    maxTokens: 20,
    timeoutMs: 15000,
  })
  // r.text exists only when the model answered, so check r.isAnswered first
  const label = r.isAnswered ? r.text.trim() : 'unknown'
  return { text: 'Label: ' + label }
})
```

When you run `/triage the export button does nothing`, the mod sends that text to the model and prints its answer, such as `Label: bug`. When the model doesn't answer, the label is `unknown`.

A Claude API failure doesn't reject the call, so check `r.isAnswered`, and read `r.reason` when it's `false`. The call rejects for a request Claude Code won't send, such as a model your organization blocks.
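
This sketch handles both failure paths, so the user can tell an unanswered request from one that was never sent. The `labelText` helper and its messages are hypothetical, and it's meant to be declared above `register`:

```javascript
// labelText is a hypothetical helper name, not part of the mods API
async function labelText($, text) {
  try {
    const r = await $.model.complete({
      model: 'haiku',
      system: 'Reply with one word: bug, feature, or question.',
      prompt: text,
      maxTokens: 20,
      timeoutMs: 15000,
    })
    if (r.isAnswered) return 'Label: ' + r.text.trim()
    // The call resolved without an answer, as it does for a Claude API failure
    return 'No label: ' + String(r.reason)
  } catch (error) {
    // The call rejected, as it does for a request Claude Code won't send
    return 'Request not sent: ' + String(error?.message ?? error)
  }
}
```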

[The types for your build](/docs/en/plugins/mods/create#get-the-types-for-your-build) list the other options, such as `effort`, and the [limits](/docs/en/plugins/mods/reference#limits) give the `maxTokens` default.

### Use prompt caching

`$.model.complete` supports the Claude API's [prompt caching](https://platform.claude.com/docs/en/build-with-claude/prompt-caching). The API caches the start of a request, called the prefix, up to a [cache breakpoint](https://platform.claude.com/docs/en/build-with-claude/prompt-caching#explicit-cache-breakpoints) that you set. When every call starts with the same long static content, such as instructions or reference material, set a breakpoint at the end of that content. Later calls then read it from the cache instead of paying the full input price for it.

To set a breakpoint, pass `prompt` as an array of `{ text }` blocks instead of a string, and add `cache: true` to the last block of the static content. Claude Code sends that block with the API's `cache_control` field. `system` takes the same array form. To decide between them, see [Choose between `prompt` and `system`](#choose-between-prompt-and-system).

> [!NOTE]
>
> Arrays of blocks require Claude Code v2.1.292 or later. Earlier versions reject an array in `prompt` with an error that ends with `takes { model, prompt } (host check)`, and they leave an array in `system` out of the request.

This version of the [`/triage` hook](#send-one-prompt) sends a long set of labeling rules before the text to label, with a breakpoint after the rules. `RULES` is a string of your own:

```javascript theme={null}
on('command.run', { command: 'triage' }, async ($, e) => {
  const r = await $.model.complete({
    model: 'haiku',
    prompt: [
      // Identical on every call, so it forms the cached prefix
      { text: RULES, cache: true },
      // Changes on every call, so it goes after the breakpoint
      { text: e.args },
    ],
  })
  return { text: 'Label: ' + (r.isAnswered ? r.text.trim() : 'unknown') }
})
```

The TTL and the number of breakpoints have these limits:

* **TTL**: a cache entry lasts five minutes after its last use. The TTL comes from the user's Claude Code settings, not from the call. For one hour, set [`subagentPromptCacheTtl`](/docs/en/prompt-caching#choose-the-ttl-yourself) to `1h`.
* **Breakpoints per request**: the API accepts [up to four](https://platform.claude.com/docs/en/build-with-claude/prompt-caching#when-to-use-multiple-breakpoints), and a request with a fifth comes back with `api-error` in `r.reason`

#### Choose between `prompt` and `system`

Put the static content that your calls share at the start of `prompt` unless you know that your requests go directly to the Claude API:

* **Directly to the Claude API, with an API key or a Claude subscription**: either field works
* **Through [Amazon Bedrock](/docs/en/amazon-bedrock), [Claude Platform on AWS](/docs/en/claude-platform-on-aws), [Google Cloud's Agent Platform](/docs/en/google-vertex-ai), [Microsoft Foundry](/docs/en/microsoft-foundry), or an [LLM gateway](/docs/en/llm-gateway)**: use `prompt`. Claude Code begins the system prompt with an [attribution block](/docs/en/llm-gateway-protocol#system-prompt-attribution-block) whose fingerprint comes from the start of the user message. The `api.anthropic.com` endpoint strips that block before caching. Other endpoints receive it as part of the prompt, so a breakpoint in `system` can miss when `prompt` starts differently.
* **In a mod that other people run**: use `prompt`, because you don't choose their provider

`system` comes before `prompt` in the prefix, so a breakpoint in `prompt` covers `system` too, and a call with a different `system` misses the cache.
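
This sketch shows the two placements side by side. `buildTriageRequest` and its `isDirectApi` flag are hypothetical: the flag is something you set yourself when you know where requests go, not a value the mods API reports.

```javascript
// buildTriageRequest and isDirectApi are hypothetical names
function buildTriageRequest(rules, text, isDirectApi) {
  // The static content, with the breakpoint at its end
  const cachedRules = { text: rules, cache: true }
  if (isDirectApi) {
    // Directly to the Claude API, a breakpoint in system also works
    return { model: 'haiku', system: [cachedRules], prompt: text }
  }
  // For any other provider, start prompt with the static content
  return { model: 'haiku', prompt: [cachedRules, { text }] }
}
```

Pass the result to `$.model.complete`. In a mod that other people run, pass `false` for the flag.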

#### Check for cache hits

The result of `$.model.complete` has a `usage` object with the API's [cache fields](https://platform.claude.com/docs/en/build-with-claude/prompt-caching#tracking-cache-performance). `usage.cache_creation_input_tokens` counts the tokens the call wrote to the cache, and `usage.cache_read_input_tokens` counts the tokens it read from the cache. When caching works, the first call writes tokens and later calls within the TTL read them.

If every call writes and none reads, the prefix differs between calls or the calls are further apart than the TTL. For a prefix that differs, see [Choose between `prompt` and `system`](#choose-between-prompt-and-system).

If both fields stay at zero on calls the model answered, nothing was cached. Check for each of these causes:

* **The prefix is too short**: the API doesn't cache a prefix under the model's [minimum length](https://platform.claude.com/docs/en/build-with-claude/prompt-caching#cache-limitations), and it returns no error
* **Prompt caching is disabled**: when a [`DISABLE_PROMPT_CACHING` variable](/docs/en/prompt-caching#disable-prompt-caching) applies to the model, Claude Code removes the breakpoints and sends the text uncached
* **Your gateway strips `cache_control`**: a gateway can [remove the field and still return success](/docs/en/prompt-caching#where-the-cache-lives)
* **Another mod rewrites the start of the text**: Claude Code then [sends it without breakpoints](#what-a-model-complete-hook-receives)
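
The checks in this section can be sketched as a small function that reads the two `usage` fields. `describeCacheUse` and its labels are hypothetical, and the sketch assumes a missing field means zero tokens:

```javascript
// describeCacheUse is a hypothetical helper; r is a $.model.complete result
function describeCacheUse(r) {
  // The counts only say something about caching when the model answered
  if (!r.isAnswered) return 'no answer'
  // Assumption: a missing field counts as zero tokens
  const read = r.usage?.cache_read_input_tokens ?? 0
  const written = r.usage?.cache_creation_input_tokens ?? 0
  if (read > 0) return 'hit: read ' + read + ' tokens'
  if (written > 0) return 'miss: wrote ' + written + ' tokens'
  return 'not cached'
}
```

Logging the result with `$.ui.log(describeCacheUse(r))` after each call should show one miss and then hits while caching works.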

### What a `model.complete` hook receives

To inspect or change other mods' requests, hook the [`model.complete`](/docs/en/plugins/mods/reference#mods-api-calls) event. For a request with a text `prompt` and no [`tools` or `from` option](/docs/en/plugins/mods/create#get-the-types-for-your-build), read the text from these fields:

* **`e.prompt`**: always a string. When the caller passed an array, it's the blocks' text concatenated in order.
* **`e.system`**: a string built the same way, or absent when the caller passed no `system`
* **`e.promptBlocks` and `e.systemBlocks`**: the caller's arrays, each present when the caller passed an array for that field

To change the text, call `next` with a copy of the event that has a new `prompt` or `system`. To keep the caller's [cache breakpoints](#use-prompt-caching), add your text at the end, as in `next({ ...e, prompt: e.prompt + NOTE })`.
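
This sketch builds that copy and leaves any request without a string `prompt` unchanged. The `withNote` helper and the text of `NOTE` are assumptions made for illustration:

```javascript
// The note's text and the withNote name are hypothetical
const NOTE = '\n\nAnswer in English.'

function withNote(e) {
  // Pass through any request that doesn't carry a text prompt
  if (typeof e.prompt !== 'string') return e
  // Append instead of prepending, so the start of the text stays the same
  return { ...e, prompt: e.prompt + NOTE }
}
```

Use it as `on('model.complete', ($, e, next) => next(withNote(e)))`.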

## Run work in the background

Work that outlives one event, such as checking on something once a minute, runs on a timer you start from `session.start`. A hook itself runs for one event and has a [time limit](/docs/en/plugins/mods/reference#limits) on its own execution time.

`$.clock.every` and `$.clock.after` take the place of `setInterval` and `setTimeout`, with the delay in milliseconds first: `$.clock.after(5000, fn)` calls `fn` once, five seconds from now. Each returns a timer with a `cancel()` method, and `await $.clock.now()` gives the time in milliseconds.

This hook looks up a pull request's checks once a minute and shows the result under the prompt. `summarize` is a function of your own that turns the command's JSON output into a few words:

```javascript theme={null}
on('session.start', async ($, e, next) => {
  // Call the function every 60,000 milliseconds, starting one minute from now
  $.clock.every(60_000, async () => {
    const status = await $.process.run(['gh', 'pr', 'checks', '--json', 'state'])
    // Replace the line under the prompt with the latest summary
    $.ui.status('checks: ' + summarize(status.stdout))
  })
  // Return without waiting for the timer, so the session starts right away
  return next(e)
})
```

The session starts as usual. A minute later, a line appears under the prompt with a `⚠`, the mod's name, and then `checks:` and your summary. It's replaced once a minute after that. The timer's callback runs outside any event, so it keeps running between turns and doesn't start one. If the callback throws, the error goes to the [debug log](/docs/en/plugins/mods/troubleshoot#read-the-debug-log) and the timer runs again at the next interval.
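
One possible `summarize` counts the checks by state. This sketch assumes the command prints a JSON array of objects that each have a string `state` field, such as `SUCCESS` or `FAILURE`:

```javascript
// Assumption: stdout is a JSON array such as [{ "state": "SUCCESS" }], or empty
function summarize(stdout) {
  const checks = stdout.trim() === '' ? [] : JSON.parse(stdout)
  if (checks.length === 0) return 'none reported'
  // A Map keeps the states in the order they first appear
  const counts = new Map()
  for (const { state } of checks) {
    const key = state.toLowerCase()
    counts.set(key, (counts.get(key) ?? 0) + 1)
  }
  return [...counts].map(([state, count]) => count + ' ' + state).join(', ')
}
```

For two `SUCCESS` checks followed by one `FAILURE`, it returns `2 success, 1 failure`.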

### Show something without starting a turn

A background job can show the user something without starting a turn. Each of these calls puts text in a different place:

| Call | What the user sees |
| :- | :- |
| `$.ui.status(text)` | One line under the prompt that stays until you change it. It starts with `⚠` and the mod's name, as in `⚠ my-mod: checks: 3 passing`. |
| `$.ui.toast(text)` | A toast notification with the mod's name that disappears after a few seconds. It's a box at the top right in [fullscreen rendering](/docs/en/fullscreen), and one line at the right under the prompt in the classic renderer. |
| `$.ui.log(text)` | A dim line in the transcript with the mod's name, as in `my-mod: build finished`. Claude doesn't read it. |
| `$.ui.notify(text)` | A notification from the user's terminal, outside Claude Code, sent the way their [`preferredNotifChannel`](/docs/en/settings-reference#preferrednotifchannel) setting specifies. The title is the mod's name unless you pass a non-empty `{ title }`, which is shown as you give it. |

`$.ui.notify` is the only one of these calls that reports a result. It resolves to `{ isSent: true, channel }` when the user's channel wrote the notification to their terminal. `channel` is the setting value for the channel that sent it, such as `kitty` or `terminal_bell`. The `terminal_bell` channel rings the bell and shows neither your text nor the title.

Otherwise the call resolves to `{ isSent: false, reason }`:

| `reason` | Meaning |
| :- | :- |
| `disabled` | The user set `preferredNotifChannel` to `notifications_disabled` |
| `no-channel` | The setting is `auto` and the user's terminal supports no notification that Claude Code can send |
| `no-surface` | The session has no terminal, as in a `-p` run, the Agent SDK, the desktop app, the VS Code extension, or a cloud session. It's also the reason for a call made while your mod is loading, before the session starts, and for a call made while Claude Code is exiting. |
| `refused` | Another mod's hook on `ui.notify` answered in Claude Code's place without sending |

The call rejects instead of resolving when `text` isn't a string, when another mod's hook on `ui.notify` returns `{ deny }`, or when writing to the terminal fails.

Your mod can't choose the channel, and Claude Code doesn't limit how often a mod notifies. The user's setting is the only switch.

When the call reaches a running session, the user's [`Notification` hooks](/docs/en/hooks#notification) run with the type `plugin_notification`. They run even when the answer is `disabled`, and in a session with no terminal, where the answer is `no-surface`. No hook runs for a call made before the session starts or while Claude Code is exiting. The hook your mod called `$.ui.notify` from is left out of that run, so a `classic.Notification` hook that notifies isn't called again for its own notification.

A terminal doesn't report whether it showed the notification, so `isSent: true` means it was sent, not that the user saw it.

This example notifies when the main conversation's turn ends without an interruption, and falls back to a toast when no notification with text went out. It doesn't wait for the notification before passing the event on, because the user's `Notification` hooks run first and can take a while:

```javascript theme={null}
on('turn.complete', ($, e, next) => {
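  // A subagent's turn has an agentId, and an interrupted turn has isAborted set
  const isMainTurn = e.agentId === undefined && !e.isAborted
  const fallBack = () => $.ui.toast('Turn finished')
  if (isMainTurn) {
    // Not awaited, and fallBack also runs if the call rejects
    $.ui.notify('Turn finished').then(sent => {
      // The terminal_bell channel sends no text, so it needs the toast too
      const hasText = sent.isSent && sent.channel !== 'terminal_bell'
      if (!hasText) fallBack()
    }, fallBack)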
  }
  return next(e)
})
```

In the [VS Code extension](/docs/en/plugins/mods/interface#draw-in-the-vs-code-extension), status lines and toasts show above the prompt box instead, and log lines show in the conversation.

### Start a turn from a background job

When a background job finds something that needs Claude's attention, it can start a turn by submitting a prompt with `$.prompt.submit({ text })`. Claude reads the text after a sentence that names your mod as the sender. To send it as the user's own words, without that sentence, add `asUser: true`. The call waits until the session is idle and then starts a new turn. It resolves when that turn starts, so don't `await` it in a handler that runs while Claude is working.
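
This sketch starts a turn when a pull request's checks begin failing, and stays quiet while they keep failing. The `checkOnce` helper and the prompt text are hypothetical, and it assumes `gh` prints a JSON array whose failed entries have the state `FAILURE`:

```javascript
// Whether the previous run already saw a failure
let wasFailing = false

// checkOnce is a hypothetical helper name, not part of the mods API
async function checkOnce($) {
  const status = await $.process.run(['gh', 'pr', 'checks', '--json', 'state'])
  // Assumption: a failed check has the state FAILURE
  const isFailing = JSON.parse(status.stdout).some(check => check.state === 'FAILURE')
  if (isFailing && !wasFailing) {
    // Not awaited, because the call resolves only when the new turn starts
    $.prompt
      .submit({ text: 'A pull request check failed. Find out why.' })
      .catch(error => $.ui.log('Prompt not submitted: ' + String(error?.message ?? error)))
  }
  wasFailing = isFailing
}
```

Declare both above `register`, and start the job from `session.start` with `$.clock.every(60_000, () => checkOnce($))`.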

### Stop background work

Timers stop after the module reloads. To stop one sooner, call its `cancel()` method. For long-running work inside a hook, use `next.signal`, an `AbortSignal` that aborts when the event your hook is handling is abandoned, for example when the user interrupts. Pass it to anything long-running.
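
This sketch combines a timer and the signal into a wait that ends early when the event is abandoned. The `sleep` helper and its error message are hypothetical, and it's meant to be declared above `register`:

```javascript
// sleep is a hypothetical helper name, not part of the mods API
function sleep($, ms, signal) {
  return new Promise((resolve, reject) => {
    // The event may already be abandoned before the wait starts
    if (signal.aborted) {
      reject(new Error('aborted'))
      return
    }
    const timer = $.clock.after(ms, () => {
      signal.removeEventListener('abort', onAbort)
      resolve()
    })
    function onAbort() {
      // Cancel the timer so its callback never runs
      timer.cancel()
      reject(new Error('aborted'))
    }
    signal.addEventListener('abort', onAbort, { once: true })
  })
}
```

Inside a hook, `await sleep($, 2000, next.signal)` waits two seconds, or rejects as soon as the signal aborts.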

### Calls and background work after the user interrupts a turn

The reason `the session was stopped and nobody has sent input since` in a result or error means the user stopped a running turn, such as with Esc or **Stop**. After that interruption, calls that start new work in the session are refused until the user's next input, such as a message at the prompt.

Apart from `$.prompt.submit` and `$.command.run`, this handling of calls and background work after an interruption requires Claude Code v2.1.304 or later.

#### Retry a refused or dropped call

Make a refused or dropped call again from a [`turn.complete`](/docs/en/plugins/mods/events#follow-a-turn) hook. Calls stay refused until the user's next input, and nothing queues or repeats them for you.

When a call's result or error contains one of these strings, keep its arguments for a later retry:

* **`the session was stopped and nobody has sent input since`**: the call was refused
* **`was removed from the queue before it ran`**: the prompt or command left the queue without running and was dropped, for example when the user stopped the turn

With this example, your background job calls `submitPrompt` in place of [`$.prompt.submit`](#start-a-turn-from-a-background-job). Put the `pendingText` variable and the `submitPrompt` function above [`register`](/docs/en/plugins/mods/reference#files), because [validation](/docs/en/plugins/mods/create#check-what-claude-code-reads-from-your-mod) refuses `$` passed to a function declared inside `register`. Put the `turn.complete` hook inside `register`. When the result or the error carries one of those strings, `submitPrompt` keeps the text in `pendingText` for the `turn.complete` hook to submit again:

```javascript theme={null}
// The text of the last refused or dropped prompt, or null
let pendingText = null

async function submitPrompt($, text) {
  let reason
  try {
    const result = await $.prompt.submit({ text })
    reason = result?.drop ?? ''
  } catch (error) {
    reason = String(error?.message ?? error)
  }
  if (reason.includes('the session was stopped and nobody has sent input since') ||
      reason.includes('was removed from the queue before it ran')) {
    pendingText = text
  }
  // Any other result or error isn't retried
}

on('turn.complete', async ($, e, next) => {
  if (pendingText !== null) {
    const text = pendingText
    // Empty pendingText before retrying, so that a second run of this hook
    // doesn't submit the same text.
    pendingText = null
    // Not awaited: the hook would stay open until the new turn starts
    submitPrompt($, text)
  }
  return next(e)
})
```

Before the user's next input, `turn.complete` can fire for the interrupted turn itself and for a subagent's turn, and calls made then are refused again. In that case `submitPrompt` keeps the text for a later `turn.complete`.

For a call that rejects, such as `$.command.run`, catch the error and test its message the way `submitPrompt` tests `reason`.
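
A sketch of that pattern for `$.command.run`. The helper names are hypothetical, and `request` stands for whatever argument you pass to `$.command.run`, which the sketch forwards without assuming its shape:

```javascript
const RETRY_MARKERS = [
  'the session was stopped and nobody has sent input since',
  'was removed from the queue before it ran',
]

// The argument of the last refused or dropped command, or null
let pendingCommand = null

// runCommand and retryPendingCommand are hypothetical helper names
async function runCommand($, request) {
  try {
    await $.command.run(request)
  } catch (error) {
    const message = String(error?.message ?? error)
    // Keep the argument only for the two retryable cases; other errors are ignored
    if (RETRY_MARKERS.some(marker => message.includes(marker))) pendingCommand = request
  }
}

function retryPendingCommand($) {
  if (pendingCommand === null) return
  const request = pendingCommand
  // Clear it first, so a second call doesn't run the same command again
  pendingCommand = null
  // Not awaited, so the calling hook can return right away
  runCommand($, request)
}
```

Declare these above `register`, and call `retryPendingCommand($)` in a `turn.complete` hook before returning `next(e)`.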

#### What refused calls return

This table lists some of the calls that can be refused. In the results, `<reason>` stands for the reason the call was refused. After an interruption, that's `the session was stopped and nobody has sent input since`. For other reasons, see [Calls refused in `claude -p` runs and Agent SDK sessions](#calls-refused-in-non-interactive-runs).

| Refused call | Result |
| :- | :- |
| `$.prompt.submit` | Resolves with `{ drop: '<reason>' }` and queues no prompt |
| `$.command.run` | Rejects with an error whose message ends with `<reason>` |
| [`$.agent.spawn`](/docs/en/plugins/mods/reference#mods-api-methods) | Resolves with `{ deny: '<reason>' }` and starts no subagent |
| `$.session.send` to a subagent that finished | Resolves with `{ isDelivered: false, reason: 'Agent "<id>" was not resumed: <reason>.' }`, where `<id>` is the subagent's id. A subagent that's still running receives the message. |
| `$.session.send` to an [agent team](/docs/en/agent-teams) teammate | Resolves with `{ isDelivered: false, reason: 'Teammate "<name>" was not messaged: <reason>.' }`, where `<name>` is the teammate's name |
| [`$.tool.call`](/docs/en/plugins/mods/reference#mods-api-methods) of Bash with `run_in_background: true`, Monitor, or CronCreate | Resolves with `{ deny: '<tool> was not run: it starts background work, a schedule or a goal, and <reason>' }`, where `<tool>` is the tool's name |

When one of these `$.session.send` or `$.tool.call` calls is refused after an interruption in an interactive session, the user can see the [`type a message to continue` toast](/docs/en/plugins/mods/troubleshoot#stopped-type-a-message-to-continue).
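
Because each call reports a refusal in a different place, one helper can read all the result shapes in the table. This is a sketch with hypothetical names, and it covers only the shapes listed here:

```javascript
// refusalText is a hypothetical helper; call is a function that makes the API call
async function refusalText(call) {
  try {
    const result = await call()
    // $.prompt.submit
    if (result?.drop !== undefined) return String(result.drop)
    // $.agent.spawn and $.tool.call
    if (result?.deny !== undefined) return String(result.deny)
    // $.session.send
    if (result?.isDelivered === false) return String(result.reason)
    // No refusal field, so the call went through
    return null
  } catch (error) {
    // $.command.run rejects instead of resolving; other errors land here too
    return String(error?.message ?? error)
  }
}
```

For example, test the value of `await refusalText(() => $.session.send({ to, text }))` for the interruption reason before keeping the arguments for a retry.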

#### Work your mod started before the interruption

After the user stops a running turn, for example with Esc, some work your mod had already started is dropped and some waits for the user's next input.

| Work | What happens until the user's next input | What to do |
| :- | :- | :- |
| A prompt from `$.prompt.submit` still in the queue | Dropped. The call resolves with `{ drop: 'the prompt was removed from the queue before it ran' }`. | Submit it again as [Retry a refused or dropped call](#retry-a-refused-or-dropped-call) shows |
| A command from `$.command.run` still in the queue | Dropped. The call rejects with an error whose message includes `the command was removed from the queue before it ran`. | Run it again as [Retry a refused or dropped call](#retry-a-refused-or-dropped-call) shows |
| A one-time job scheduled with a tool such as CronCreate that comes due before the user's next input | Starts no turn then, and runs after that input | Nothing needed |
| A recurring job scheduled with a tool such as CronCreate that comes due before the user's next input | Starts no turn then. The job loses that run and keeps its schedule. | Nothing needed |
| An event from a monitor your mod started | The monitor keeps running, and Claude Code drops the events the monitor raises while running. | Nothing can be done |
| A subagent your mod spawned and later resumed with `$.session.send` that finishes before the user's next input | Its finish notice waits, and reaches the conversation after that input | Nothing needed |
| A foreground Bash or PowerShell command from `$.tool.call` that was already running when the user stopped the turn and reaches its timeout before their next input | Stopped at its timeout instead of [moving to the background](/docs/en/tools-reference#foreground-commands-that-move-to-the-background). The call resolves with `isError` set, and the output includes the line `Ended instead of moving to the background: plugins' input is held, by a Stop or by the host's limits.` | Run it again after the user's next input, as [Retry a refused or dropped call](#retry-a-refused-or-dropped-call) shows |

### Calls refused in `claude -p` runs and Agent SDK sessions

In a `claude -p` run or an [Agent SDK](/docs/en/agent-sdk/overview) session, a result such as `{ drop: 'the run reached its --max-turns limit' }` means the run refused your mod's call.

A refused `$.prompt.submit` resolves with `{ drop: '<reason>' }`. Other refused calls, such as `$.command.run` and `$.agent.spawn`, give the results shown in [What refused calls return](#what-refused-calls-return) with the reason in place of `<reason>`. Find your `<reason>` below for what to do about it:

* **`the run reached its --max-turns limit`**: turns from your mod's prompts and from subagents it spawns count toward [`--max-turns`](/docs/en/cli-reference#cli-flags) or the Agent SDK's [turn limit](/docs/en/agent-sdk/configuration#limit-turns-and-spend). For more turns, start the run with a higher limit. If you can't, have your mod stop making the refused call. If the run takes another prompt from the user or the SDK application, the turn count resets and the run accepts calls again.
* **`the run is past its --max-budget-usd limit`**: start the run with a higher `--max-budget-usd`, or raise the Agent SDK's [spend limit](/docs/en/agent-sdk/configuration#limit-turns-and-spend). If you can't, have your mod stop making the refused call. The limit applies to the run's total cost so far. That total keeps adding up when the run takes another prompt, so a retry returns the same reason.
* **`the host has ended its input`**: for example, the SDK application ended its [streaming input](/docs/en/agent-sdk/streaming-vs-single-mode), or stdin closed on a run started with [`--input-format stream-json`](/docs/en/cli-reference#cli-flags). The run is ending and takes no more input, so a retry returns the same reason. Have your mod stop making the refused call. If you start the run yourself, next time keep that input open until your mod has no more calls to make.
* **`the session was stopped and nobody has sent input since`**: the run was [interrupted](#calls-and-background-work-after-the-user-interrupts-a-turn), for example with the Agent SDK's [`interrupt()`](/docs/en/agent-sdk/typescript#query-object). To make the call again after the next message from the user or the SDK application, follow [Retry a refused or dropped call](#retry-a-refused-or-dropped-call).
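
From the mod's side, these four reasons can be sketched as a lookup that says whether a later retry can succeed. The `nextStep` helper and the labels it returns are hypothetical:

```javascript
// The labels and the nextStep name are hypothetical
const NEXT_STEPS = [
  // The turn count resets if the run takes another prompt
  ['the run reached its --max-turns limit', 'wait-for-input'],
  // The total cost keeps adding up, so a retry gets the same reason
  ['the run is past its --max-budget-usd limit', 'stop'],
  // The run is ending and takes no more input
  ['the host has ended its input', 'stop'],
  // Calls are accepted again after the next message
  ['the session was stopped and nobody has sent input since', 'wait-for-input'],
]

function nextStep(reason) {
  // Match with includes, because some results wrap the reason in more text
  const match = NEXT_STEPS.find(([marker]) => reason.includes(marker))
  return match ? match[1] : 'unknown'
}
```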

### A `claude -p` run with your mod never exits

If your mod submits a prompt at the end of every turn, each prompt starts another turn. Without [`--max-turns`](/docs/en/cli-reference#cli-flags) or `--max-budget-usd`, a `claude -p` run that loads the mod goes on until you stop it yourself.

To make the run end on its own, add either flag to the command in your shell. If other people start the run, have your mod stop submitting prompts once its work is done. This command adds `--max-turns`:

```bash theme={null}
claude -p "find the TODOs" --max-turns 5
```

Once the run reaches that limit, the mod's next prompt is [refused](#calls-refused-in-non-interactive-runs) instead of starting a turn, and the run ends.

If the run still goes past the limit, run `claude --version` in your shell, and [update Claude Code](/docs/en/setup#update-claude-code) if yours is earlier than v2.1.304. The mod's prompts are refused at the limit from v2.1.299. If your mod spawns subagents, their turns count toward `--max-turns` from v2.1.304.
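
To make the mod stop on its own, one option is a cap on how many prompts it submits. In this sketch, the `maybeFollowUp` helper, the cap of three, and the prompt text are assumptions, and a check that the work is done could replace the cap:

```javascript
// Assumption: three follow-up prompts are enough for this mod's work
const MAX_FOLLOW_UPS = 3
let followUps = 0

// maybeFollowUp is a hypothetical helper; it returns whether it submitted a prompt
function maybeFollowUp($, e) {
  // Skip subagent turns and interrupted turns
  if (e.agentId !== undefined || e.isAborted) return false
  // Past the cap, submit nothing, so no further turn starts
  if (followUps >= MAX_FOLLOW_UPS) return false
  followUps += 1
  // Not awaited, so the hook doesn't stay open until the new turn starts
  $.prompt
    .submit({ text: 'Continue with the next TODO.' })
    .catch(error => $.ui.log('Prompt not submitted: ' + String(error?.message ?? error)))
  return true
}
```

Declare these above `register`, and call `maybeFollowUp($, e)` in a `turn.complete` hook before returning `next(e)`.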

## Send and receive messages between sessions

A mod can send a plain-text message to another of your sessions, to one of this session's subagents, or to a teammate in its [agent team](/docs/en/agent-teams). It can also observe the messages that arrive and leave.

To send one, call `$.session.send({ to, text })`, which makes the same delivery the SendMessage tool makes. Set `to` by who receives the message:

* **Another of your sessions**: `{ sessionId }`
* **A subagent or teammate**: `{ agentId }`, with an id from `$.agent.list()`
* **The sender of a message you received**: the string address that message came from

The call resolves once the message is queued, with `{ isDelivered: true }`. When nothing was delivered, it resolves with `{ isDelivered: false, reason }`, and `reason` says why.

This hook answers a `/ping` command, [registered as a command](#add-a-command), by asking the session whose id you type after it for a status:

```javascript theme={null}
on('command.run', { command: 'ping' }, async ($, e) => {
  // e.args is the session id typed after /ping
  const sent = await $.session.send({ to: { sessionId: e.args }, text: 'Status? One line.' })
  // The call resolves either way, so check isDelivered to learn what happened
  if (!sent.isDelivered) $.ui.toast('Not delivered: ' + sent.reason)
  // An empty result prints nothing in this session's transcript
  return {}
})
```

When the message is queued, nothing appears in your session, and the other session's Claude reads `Status? One line.` When nothing was delivered, a toast notification gives the reason.

The `session.receive` and `session.send` events let a mod observe messages as they arrive and leave. Return `next(e)` from either hook to pass the message through unchanged:

| Event | Fires when | Useful fields |
| :- | :- | :- |
| `session.receive` | A message arrives for this session, before Claude reads it | `e.text`, and `e.origin.kind`, such as `peer` or `peer-send-message` for another session or agent, `task-notification`, or `scheduled-trigger`. Return `{ consumed: reason }` to keep it from Claude. |
| `session.send` | A message is about to leave, from the SendMessage tool or a mod | `e.to`, `e.text`, and `e.origin.kind`, which is `model` or `plugin` |

The `session.receive` event doesn't fire for a message that the session's [inbound controls](/docs/en/cross-session-messaging#control-inbound-messages) refuse on arrival. A message that's held for your approval reaches the hook first, so a mod can read a message you haven't approved yet. The hook's `next(e)` rejects when the message isn't delivered.
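
This sketch observes both directions without changing any message. The names `observeSend` and `observeReceive` and the toast text are hypothetical, and rethrowing the rejection is one reasonable choice, not a requirement of the API:

```javascript theme={null}
// Hypothetical hook for session.send
async function observeSend($, e, next) {
  // origin.kind is 'plugin' when a mod, not Claude, sends the message
  if (e.origin.kind === 'plugin') $.ui.toast('A mod is sending: ' + e.text)
  return next(e)
}

// Hypothetical hook for session.receive
async function observeReceive($, e, next) {
  try {
    // Await here so that a rejection lands in the catch block
    return await next(e)
  } catch (error) {
    $.ui.toast('An incoming message was not delivered')
    // Rethrow so the rejection still reaches whatever called this hook
    throw error
  }
}
```

Register them with `on('session.send', observeSend)` and `on('session.receive', observeReceive)`.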

The sender's name on a received message is whatever the sender wrote, so don't base a decision on it.
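
This sketch decides on `e.origin.kind` and the text instead. It shows some peer messages as a toast and keeps them from Claude. The `note:` prefix and the name `showPeerNotes` are hypothetical:

```javascript theme={null}
// Hypothetical convention: peers start side notes with this prefix
const NOTE_PREFIX = 'note:'

// Hypothetical hook for session.receive
async function showPeerNotes($, e, next) {
  const kind = e.origin.kind
  const isFromPeer = kind === 'peer' || kind === 'peer-send-message'
  if (isFromPeer && e.text.startsWith(NOTE_PREFIX)) {
    $.ui.toast(e.text.slice(NOTE_PREFIX.length).trim())
    // Returning consumed keeps the message from Claude
    return { consumed: 'shown as a toast' }
  }
  // Every other message passes through unchanged
  return next(e)
}
```

Register it with `on('session.receive', showPeerNotes)`. Because a held message reaches the hook first, the toast can show a note you haven't approved yet.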

## Reach files, processes, and the network

A mod reaches the file system, processes, and the network through the mods API, with the same permissions as the user running Claude Code. The hooks module itself has no Node.js APIs, no timer globals such as `setTimeout`, and no network or file access of its own. Standard JavaScript and web APIs such as `URL`, `TextEncoder`, `AbortController`, and `crypto.subtle` are available. Each namespace below covers one kind of access:

| Namespace | What it does |
| :- | :- |
| `$.fs` | `read(path)`, `write(path, text)`, `exists(path)`, `stat(path)`, and `list(path)` work on files and directories |
| `$.process` | `run(['git', 'status'])` starts a command and resolves when it exits. `spawn` streams a long-running command's output. `open({ argv: ['cat'] })` starts a process you can write to and read from. It resolves with a `token` field that you pass to `send`, `read`, `signal`, `end`, and `close`, as in `read({ token })`. `open` requires Claude Code v2.1.336 or later. |
| `$.http` | `fetch(url, init)` over `http` or `https`. It resolves to `{ status, ok, headers, text }` once the body is read. |
| `$.store` | A JSON key-value store of your plugin's own, kept between local sessions on the same machine. For how long values last, locally and in Anthropic-hosted cloud sessions, see [Keep state](/docs/en/plugins/mods/interface#keep-state). |
| `$.env` | `get` and `set` environment variables. Write the name as a string literal. |
| `$.settings` | `read()` resolves to all settings, merged into one object. With `{ source }` or `{ key }`, it resolves to [one source's settings or one key's value](#read-one-source-or-one-key) instead. |
| `$.session` | `messages()` returns the transcript as a list of `{ role, text, toolUses }`. Also the working directory, model, and more. [`usage()`](/docs/en/plugins/mods/reference#mods-api-methods) returns context window use and plan limits. |
| `$.mcp` | `call` a tool on a connected MCP server |
| `$.wasm` | `compile('./engine.wasm')` turns a file of up to 64 MiB into a module you pass to `WebAssembly.instantiate`. Write the path as a string literal, relative to the calling file. Requires Claude Code v2.1.326 or later. |
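
This sketch combines `$.http` and `$.fs` in a command hook that downloads a file and writes it to disk. The URL, the path, and the name `syncNotes` are hypothetical:

```javascript theme={null}
// Hypothetical URL and path
const NOTES_URL = 'https://example.com/notes.txt'
const NOTES_PATH = 'notes.txt'

// Hypothetical hook for command.run
async function syncNotes($) {
  const response = await $.http.fetch(NOTES_URL)
  if (!response.ok) return { text: 'Download failed with status ' + response.status }

  await $.fs.write(NOTES_PATH, response.text)
  return { text: 'Updated ' + NOTES_PATH }
}
```

After you [register a command](#add-a-command) such as `sync-notes`, handle it with `on('command.run', { command: 'sync-notes' }, syncNotes)`.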

Files, processes, and requests have a few rules of their own:

* **Paths**: in `$.fs` and `$.process`, a relative path resolves against the working directory of the session, or of the subagent whose event the hook is handling
* **`$.fs.list`**: returns one directory's entries as `{ name, kind, size, isLink, mtimeMs }` and isn't recursive. The `mtimeMs` field is a file's modification time in milliseconds since the epoch, or `0` for any other kind of entry.
* **`$.process.run`**: takes an argument list and uses no shell. It resolves to `{ exitCode, stdout, stderr }` whatever the exit code. It rejects if the program can't start or is still running at the timeout, which is 30 seconds by default, so wrap it in `try` and `catch`.
* **`$.http.fetch`**: follows up to five redirects. On a redirect to a different origin, it keeps only the `accept`, `accept-language`, `content-type`, and `user-agent` request headers you set and drops the rest, so a request that depends on another header, such as `Authorization`, can fail after that redirect. The [limits](/docs/en/plugins/mods/reference#limits) give its timeout and body sizes.
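
These two command hooks sketch the `$.process.run` and `$.fs.list` rules. The names `showChanges` and `showNewestFile` are hypothetical, and the first hook assumes `stdout` and `stderr` are strings:

```javascript theme={null}
// Hypothetical hook for command.run: list uncommitted changes
async function showChanges($) {
  try {
    // One array entry per argument, because no shell splits the command
    const { exitCode, stdout, stderr } = await $.process.run(['git', 'status', '--short'])
    // A nonzero exit code resolves, so check it here (assumption: string output)
    if (exitCode !== 0) return { text: 'git failed: ' + stderr.trim() }
    return { text: stdout.trimEnd() || 'No changes' }
  } catch (error) {
    // git couldn't start, or it was still running at the timeout
    return { text: 'Could not run git: ' + error.message }
  }
}

// Hypothetical hook for command.run: name the newest file in the working directory
async function showNewestFile($) {
  const entries = await $.fs.list('.')
  // mtimeMs is 0 for anything that isn't a file, so this drops those entries
  const files = entries.filter((entry) => entry.mtimeMs > 0)
  if (files.length === 0) return { text: 'No files here' }
  const newest = files.reduce((a, b) => (b.mtimeMs > a.mtimeMs ? b : a))
  return { text: newest.name }
}
```

The first hook handles failure in two places because a command that fails resolves, while a command that never starts rejects.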

File, process, network, and most other mods API calls are also [events](/docs/en/plugins/mods/reference#mods-api-calls), such as `fs.read` for `$.fs.read`. A mod [earlier in the chain](/docs/en/plugins/mods/events#the-order-mods-run-in) can observe, rewrite, or refuse those calls.
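
As a minimal sketch of observing, this pair of hooks counts `$.fs.read` calls and reports the total. The names are hypothetical, and it assumes these events use the same `($, e, next)` hook shape as the others and that module-level state lasts between hook calls:

```javascript theme={null}
// Assumption: this counter persists across the session's hook calls
let readCount = 0

// Hypothetical hook for fs.read: count the call, then let it run unchanged
async function countReads($, e, next) {
  readCount += 1
  return next(e)
}

// Hypothetical hook for command.run: report the count so far
async function showReadCount() {
  return { text: 'File reads seen: ' + readCount }
}
```

Register the first with `on('fs.read', countReads)` and the second on a command of your own.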

A mod can refuse your `$.process.spawn` call after the command has produced output or exited, and nothing the command did is undone. The call then rejects with a message that ends with one of these strings and the refusing mod's reason:

* **`$.process.spawn started, and a plugin withheld its result:`**: the refusing mod hadn't read the command's output to the end. Claude Code stops the command if it's still running.
* **`$.process.spawn ran, and a plugin withheld its result:`**: the refusing mod had read the command's output to the end, so the command had exited
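
To tell the two cases apart in a `catch` block, one option is to look for each string in the message. The helper `parseSpawnRefusal` and its return shape are hypothetical, and it assumes the rejection is an `Error` whose `message` holds the text:

```javascript theme={null}
const SPAWN_REFUSALS = [
  ['started', '$.process.spawn started, and a plugin withheld its result:'],
  ['ran', '$.process.spawn ran, and a plugin withheld its result:'],
]

// Hypothetical helper: returns { stage, reason }, or null for any other error
function parseSpawnRefusal(error) {
  // Assumption: the text is on error.message
  const message = String(error.message)
  for (const [stage, marker] of SPAWN_REFUSALS) {
    const at = message.indexOf(marker)
    // The refusing mod's reason follows the marker
    if (at !== -1) return { stage, reason: message.slice(at + marker.length).trim() }
  }
  return null
}
```

In both cases the command may already have changed something, so check its effects before you run it again.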

### Read all settings, one source, or one key

`$.settings.read()` resolves to one object that holds the settings from all sources in use, merged by [precedence](/docs/en/settings#settings-precedence). Pass `{ source }` to read one source instead, `{ key }` to read one key, or both:

| Call | Resolves to |
| :- | :- |
| `$.settings.read()` | The merged settings as one object. Its top-level keys are those of a `settings.json` file, such as `permissions` and `hooks`. |
| `$.settings.read({ source: 'policy' })` | That one source's settings as one object, or `{}` when that source holds no settings |
| `$.settings.read({ key: 'spinnerTipsEnabled' })` | That key's value in the merged settings, or `undefined` when the key isn't set |
| `$.settings.read({ key: 'spinnerTipsEnabled', source: 'user' })` | That key's value in that one source, or `undefined` when that source doesn't set it |
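
Because an unset key resolves to `undefined`, a mod that needs a value has to supply its own fallback. In this sketch, the name `showTipsSetting` and the fallback of `true` are assumptions:

```javascript theme={null}
// Hypothetical hook for command.run
async function showTipsSetting($) {
  const value = await $.settings.read({ key: 'spinnerTipsEnabled' })
  // ?? keeps an explicit false, where || would replace it.
  // Assumption: true is this mod's own fallback for an unset key.
  const isEnabled = value ?? true
  return { text: 'Spinner tips are ' + (isEnabled ? 'on' : 'off') }
}
```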

For `source`, pass the name of the one settings source to read:

* **`user`**: `~/.claude/settings.json`
* **`project`**: `.claude/settings.json`
* **`local`**: `.claude/settings.local.json`
* **`flag`**: what you pass with `--settings`, and the SDK's inline settings
* **`policy`**: [managed settings](/docs/en/managed-settings#how-claude-code-combines-managed-sources)
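
Reading one key from each source in turn shows where a setting comes from. This sketch handles a hypothetical command that takes a key name as its argument, and the name `showSettingSources` is also hypothetical:

```javascript theme={null}
const SOURCES = ['user', 'project', 'local', 'flag', 'policy']

// Hypothetical hook for command.run: e.args is a top-level key name
async function showSettingSources($, e) {
  const key = e.args.trim()
  if (!key) return { text: 'Type a setting name after the command' }

  const lines = []
  for (const source of SOURCES) {
    const value = await $.settings.read({ key, source })
    // undefined means this source doesn't set the key
    if (value !== undefined) lines.push(source + ': ' + JSON.stringify(value))
  }
  return { text: lines.join('\n') || 'No source sets ' + key }
}
```

The hook lists every source that sets the key. For the value in effect, call `$.settings.read({ key })` with no `source`.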

For `key`, pass the exact name of one top-level key, not a dotted path into a nested object. The `key` argument requires Claude Code v2.1.304 or later.
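
To reach a nested value, read its top-level key and step into the result. This sketch counts the rules in `permissions.allow`. The name `countAllowRules` is hypothetical, and it assumes `allow` is an array, as in a `settings.json` file:

```javascript theme={null}
// Hypothetical hook for command.run
async function countAllowRules($) {
  // key takes 'permissions', not the dotted path 'permissions.allow'
  const permissions = await $.settings.read({ key: 'permissions' })
  // Either level can be missing (assumption: allow is an array when set)
  const rules = permissions?.allow ?? []
  return { text: rules.length + ' allow rule(s)' }
}
```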

## Next steps

* [React to events](/docs/en/plugins/mods/events): hook tool calls, prompts, and turns
* [Draw in the interface](/docs/en/plugins/mods/interface): show what your mod collects in a pane or above the prompt
* [Test a mod](/docs/en/plugins/mods/test): stub any of these calls in a test
* [Mods reference](/docs/en/plugins/mods/reference): where to look up a method, and the limits