# Create a mod
Source: https://code.claude.com/docs/en/plugins/mods/create

Have Claude write a Claude Code mod from a description, or write one yourself that counts tool calls and adds a command. Learn the reload and validate loop.

A mod is a Claude Code [plugin](/docs/en/plugins/overview) with an entry file, called the hooks module: a JavaScript or TypeScript file whose functions Claude Code calls when events happen. To make one:

* **Ask Claude to write it**: [describe what you want](#ask-claude-for-a-mod) in a Claude Code session
* **Write it yourself**: [follow the tutorial](#write-a-mod-yourself) to learn how a mod's code works. You don't need Node.js, a bundler, or a build step, because Claude Code loads `.js` and `.ts` files directly.

If you haven't decided whether a mod is the right tool, read the [comparison on the overview](/docs/en/plugins/mods/overview#compare-mods-settings-hooks-skills-and-mcp-servers) first.

> [!NOTE]
>
> Use Claude Code v2.1.287 or later. In your shell, run `claude --version` to check. To see whether mods can load for you, see [Check whether mods can load](/docs/en/plugins/mods/troubleshoot#check-whether-mods-can-load).

## Ask Claude for a mod

Describe the mod you want in an interactive Claude Code session, and Claude writes it using the built-in `plugin-authoring` [skill](/docs/en/skills). Claude can load the skill when you ask for a mod, or you can load it yourself by running `/plugin-authoring` at the Claude Code prompt.

In `auto` and `bypassPermissions` [permission modes](/docs/en/permission-modes), Claude Code [can load the mod without asking you](#sessions-that-skip-the-approval). To be asked first, start a new session in `default` or `acceptEdits` mode, or [switch](/docs/en/permission-modes#switch-permission-modes) to either mode before you ask for the session's first mod. In [some sessions](#sessions-that-cant-load), the mod can't load.

**1. Describe the mod**

Ask for the mod in your own words, for example `make a mod that shows the current git branch above the prompt`.

Claude writes the mod in a directory of its own in the session's mods folder, which is `~/.claude/dev-mods/` followed by the session's ID. A mod's full path looks like `~/.claude/dev-mods/3f2a9c1e-5b7d-4e8a-9c21-6d0f4b8a7e13/git-branch/`.

**2. Approve the mod's files**

In `default` and `acceptEdits` modes, approve each of the mod's files before Claude creates it. Claude Code asks because the mods folder is a [protected path](/docs/en/permission-modes#protected-paths).

**3. Turn on the mod**

If Claude Code asks whether to turn on the mods Claude writes in this session, choose an answer:

* **Turn them on**: enables hot reloading. The mods load when the turn ends, and reload after each turn that changes their code. Your answer lasts for the session, including after you resume it.
* **Not now**: the mods [load without asking the next time that session starts](#sessions-that-skip-the-approval)

**4. Check that the mod loaded**

Run `/plugin` at the Claude Code prompt and press Tab until the **Installed** tab is selected. It lists the mod, and you can turn it off there.

**5. Try the mod**

If you asked for the git branch mod in the first step, look for the current branch name above the prompt box. To adjust the mod, tell Claude what to change.

If a transcript line that starts with the mod's name says the [change didn't load](/docs/en/plugins/mods/troubleshoot#this-mods-change-didnt-load), ask Claude for a fix. Paste that line into your message so that Claude sees it.

### Use the mod in other sessions

A mod Claude wrote loads only in the session that made it, and Claude Code deletes that session's mods folder once it's older than [`cleanupPeriodDays`](/docs/en/settings-reference#cleanupperioddays). To keep the mod, copy its directory out of the mods folder to a place of your own, such as `~/mods/git-branch`. Then choose how to load it:

* **In a session you start**: in your shell, run `claude --plugin-dir ~/mods/git-branch`
* **For other people**: [add it to a marketplace](#share-your-mod) so they can install it

### Sessions that load a mod without asking

Claude Code can enable hot reloading without asking in `auto` and `bypassPermissions` modes, and the mods load when the turn ends.

When you resume a session, interactively or with `claude -p`, the mods already in its mods folder [can load](#sessions-that-cant-load) without asking. To keep a mod from loading when you resume, delete its directory.

### Sessions where a mod Claude writes can't load

A mod Claude writes doesn't load in these cases, and Claude Code doesn't ask to load it:

* **Nobody is there to approve**: the session is in [`dontAsk` mode](/docs/en/permission-modes#allow-only-pre-approved-tools-with-dontask-mode), or Claude writes the mod during a `claude -p` run in a mode that asks first
* **An interactive session where the workspace isn't trusted**: you haven't accepted the trust prompt for the directory
* **Mods are disabled**: you started with `--safe-mode` or `--bare`, you set `disableAllHooks`, or your organization's [managed settings block mods](/docs/en/plugins/mods/admin#choose-how-much-to-allow)
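The three cases can be sketched as one check. This is a reading of the list, not Claude Code's own logic: the `blockedReason` function and the `session` fields are hypothetical, and it assumes "a mode that asks first" means `default` or `acceptEdits`.

```javascript
// Hypothetical helper: returns why a mod Claude writes can't load, or null.
// The session fields are assumptions, not a Claude Code API.
function blockedReason(session) {
  // Assumption: these are the modes that ask before loading a mod
  const asksFirst = session.mode === 'default' || session.mode === 'acceptEdits'

  if (session.mode === 'dontAsk' || (session.isPrintRun && asksFirst)) {
    return 'nobody is there to approve'
  }
  // The trust case applies to interactive sessions only
  if (!session.isPrintRun && !session.trusted) {
    return 'workspace is not trusted'
  }
  // Stands for --safe-mode, --bare, disableAllHooks, or managed settings
  if (session.modsDisabled) {
    return 'mods are disabled'
  }
  return null
}

console.log(blockedReason({ mode: 'default', isPrintRun: true })) // nobody is there to approve
console.log(blockedReason({ mode: 'auto', isPrintRun: false, trusted: true })) // null
```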

## Write a mod yourself

In this tutorial you build a mod named `first-mod` that counts the tool calls Claude makes, shows the count beside the spinner while Claude works, and adds a `/tally` command that prints it. You then read the type declarations Claude Code writes beside your mod and run `claude plugin validate`. Together they show you the events and methods your version offers and what Claude Code reads from your code.

This recording shows the finished mod. The spinner counts tool calls, `/tally` prints the count, and an edit to the code takes effect while the session runs:

> [video] In a Claude Code session, the prompt `list the files here and read the README` is typed and sent. The spinner reads `Thinking · tool calls: 1` and the count rises as Claude works. The `/tally` command prints `first-mod: Claude has made 3 tool calls since this mod loaded`. A line says `first-mod` reloaded and lists its four hooks. On the next prompt the spinner reads `Thinking · tools used: 1`.

You write three files:

```text theme={null}
first-mod/
├── .claude-plugin/
│   └── plugin.json
└── hooks/
    ├── hooks.json
    └── register.js
```

* **`plugin.json`**: the plugin's [manifest](/docs/en/plugins/manifest-reference)
* **`hooks.json`**: [points to your code file](/docs/en/plugins/mods/reference#files)
* **`register.js`**: your code, called the hooks module

**1. Create the plugin directory**

Create the two directories that hold the files:

> [tab] Bash or Zsh
>
> ```bash theme={null}
> mkdir -p first-mod/.claude-plugin first-mod/hooks
> ```

> [tab] PowerShell
>
> ```powershell theme={null}
> New-Item -ItemType Directory -Force first-mod\.claude-plugin, first-mod\hooks
> ```

**2. Write the manifest**

Every mod needs a plugin [manifest](/docs/en/plugins/manifest-reference). This mod's manifest has no special fields. Save this as `first-mod/.claude-plugin/plugin.json`:

```json first-mod/.claude-plugin/plugin.json theme={null}
{
  "name": "first-mod",
  "version": "0.1.0",
  "description": "Counts Claude's tool calls, shows the count beside the spinner, and adds a /tally command",
  "author": { "name": "Your Name" }
}
```

**3. Tell Claude Code where your code is**

When Claude Code loads a plugin, it reads the plugin's `hooks/hooks.json`. The `modules` key in that file gives the path to your code, and a plugin with that key is a mod. List one path, relative to `hooks.json`. Here it points to `register.js`, which you write in the next step.

Save this as `first-mod/hooks/hooks.json`:

```json first-mod/hooks/hooks.json theme={null}
{
  "description": "The first-mod hooks module",
  "modules": ["./register.js"]
}
```
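Because the path is relative to `hooks.json` and not to the plugin's root, repeating the `hooks/` directory in it points at the wrong file. This sketch uses standard URL resolution as a stand-in for Claude Code's own path handling, with a hypothetical location for the plugin:

```javascript
// Hypothetical location of hooks.json
const hooksJson = 'file:///home/you/first-mod/hooks/hooks.json'

// Resolve a `modules` entry against the directory that holds hooks.json
const resolveModule = (entry) => new URL(entry, hooksJson).pathname

console.log(resolveModule('./register.js')) // /home/you/first-mod/hooks/register.js
console.log(resolveModule('./hooks/register.js')) // /home/you/first-mod/hooks/hooks/register.js
```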

**4. Write the code**

`register.js` holds the mod's code and is called the hooks module. When the mod loads, Claude Code calls the `register` function the file exports and passes it a function named [`on`](/docs/en/plugins/mods/events#how-a-hook-handles-an-event). Each call to `on` registers an event handler, called a hook, for the event it names.

Save this as `first-mod/hooks/register.js`:

```javascript first-mod/hooks/register.js theme={null}
// The count, shared by the hooks below
let calls = 0

// Claude Code calls this each time the mod loads or reloads
export function register(on) {
  // Runs when the session starts, before your first prompt, and after each reload
  on('session.start', async ($, e, next) => {
    // Add the /tally command
    await $.command.register({
      name: 'tally',
      description: 'Show how many tool calls Claude has made',
    })
    // Let the session start as usual
    return next(e)
  })

  // Runs each time Claude is about to use a tool
  on('tool.call', async ($, e, next) => {
    calls += 1
    // Ask Claude Code to draw the interface again, so the new count shows
    $.ui.invalidate('ui.render')
    // Let the tool run as usual
    return next(e)
  })

  // Runs when you type /tally, and only then, because of the matcher
  on('command.run', { command: 'tally' }, async () => {
    // The text to print in the transcript
    return { text: 'Claude has made ' + calls + ' tool calls since this mod loaded' }
  })

  // Runs each time Claude Code draws the spinner
  on('ui.render', { component: 'Spinner' }, async ($, e, next) => {
    // Keep Claude Code's spinner, with the count added after its word
    return next({ ...e, props: { ...e.props, suffix: ' · tool calls: ' + calls + '…' } })
  })
}
```

The file keeps a count in `calls` and registers four hooks:

* **[`session.start`](/docs/en/plugins/mods/api#add-a-command-or-a-tool)** runs when the session starts, before your first prompt, and again each time the mod reloads. It adds the `/tally` command to Claude Code.
* **[`tool.call`](/docs/en/plugins/mods/events#guard-or-change-a-tool-call)** runs each time Claude is about to use a tool. It adds one to `calls` and asks Claude Code to draw the interface again.
* **[`command.run`](/docs/en/plugins/mods/api#add-a-command)** runs when you type `/tally`. It returns the text to print.
* **[`ui.render`](/docs/en/plugins/mods/interface#pick-where-to-draw)** runs each time Claude Code draws the spinner. It adds the count after the spinner's word.
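The `ui.render` hook spreads both `e` and `e.props` so that it adds `suffix` without dropping the spinner's other props or changing the original event. A minimal sketch, in which `otherProp` is a placeholder for the spinner's other props:

```javascript
// Sample data: `otherProp` is a placeholder for the spinner's other props
const e = { component: 'Spinner', props: { otherProp: 'kept' } }
const suffix = ' · tool calls: 2…'

// Copy both levels, as the hook does
const changed = { ...e, props: { ...e.props, suffix } }
// Copy only the top level, which replaces props entirely
const lossy = { ...e, props: { suffix } }

console.log(changed.props.otherProp + changed.props.suffix) // kept · tool calls: 2…
console.log(lossy.props.otherProp) // undefined
console.log(e.props.suffix) // undefined, because the original event is unchanged
```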

[How the example mod works](#how-the-example-mod-works) explains the three arguments each hook takes and what each one returns.

**5. Load the mod**

Start Claude Code with the `--plugin-dir` flag, which loads a plugin directory for one session without installing it:

```bash theme={null}
claude --plugin-dir ./first-mod
```

**6. Try the mod**

Ask Claude to do something that takes a few tool calls, such as `list the files here and read the README`. While Claude works, the spinner's word is followed by a count that rises, as in `Thinking · tool calls: 2…`. When Claude finishes, type `/tally` and press Enter. The transcript shows `first-mod: Claude has made 2 tool calls since this mod loaded`, with your own count. Claude Code puts the plugin's name in front of the command's text.

To check the command without an interactive session, run it in non-interactive mode:

```bash theme={null}
claude -p "/tally" --plugin-dir ./first-mod
```

```text theme={null}
first-mod: Claude has made 0 tool calls since this mod loaded
```

If `/tally` isn't in the command list, the module didn't load. See [Find out why a mod does nothing](/docs/en/plugins/mods/troubleshoot#find-out-why-a-mod-does-nothing).

**7. Change the code while the session runs**

Leave the session open. In `register.js`, change `' · tool calls: '` to `' · tools used: '` in the `ui.render` hook and save. Only the highlighted `return` line changes:

```javascript first-mod/hooks/register.js {4} theme={null}
  // Runs each time Claude Code draws the spinner
  on('ui.render', { component: 'Spinner' }, async ($, e, next) => {
    // Keep Claude Code's spinner, with the count added after its word
    return next({ ...e, props: { ...e.props, suffix: ' · tools used: ' + calls + '…' } })
  })
```

A line in the transcript says `first-mod` reloaded and lists its hooks, and the next spinner uses the new text, as in `Thinking · tools used: 1…`.

### How the example mod works

Each function you pass to `on` is a hook, which is an event handler. Claude Code passes every hook the same three arguments:

* **The mods API**, named `$`: every method a mod can call to reach outside itself, in [namespaces](/docs/en/plugins/mods/api) such as `$.ui` and `$.command`
* **The event**, named `e`: the [event's input](/docs/en/plugins/mods/events#how-a-hook-handles-an-event) as plain data, such as a tool call's name and arguments
* **The next handler**, named [`next`](/docs/en/plugins/mods/events#how-a-hook-handles-an-event): a function that passes the event on to the other mods and then to Claude Code's own behavior, and returns the result

The hooks in `first-mod` handle their events in these ways:

* **Observe**: the `session.start` and `tool.call` hooks return `next(e)`, so the session starts and the tool runs as usual
* **Answer**: the `command.run` hook returns its own result and never calls `next`. The second argument to `on`, `{ command: 'tally' }`, is a filter, called a [matcher](/docs/en/plugins/mods/events#filter-which-events-a-hook-handles), so the hook runs only for `/tally`.
* **Rewrite**: the `ui.render` hook calls `next` with a copy of `e` whose `suffix` holds the count, so Claude Code draws its usual spinner with your text after the word
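The three patterns differ only in what a hook does with `next`. This sketch models the handlers as a simple middleware chain. The `dispatch` function and the `text` field are hypothetical, the hooks are synchronous for brevity, and Claude Code's own dispatcher may work differently.

```javascript
// Hypothetical dispatcher: each hook's `next` runs the following hook,
// and the last `next` runs the built-in behavior
function dispatch(hooks, $, event, builtIn) {
  const run = (i, e) =>
    i < hooks.length ? hooks[i]($, e, (passed) => run(i + 1, passed)) : builtIn(e)
  return run(0, event)
}

const seen = []
// Observe: record the event, then pass it on unchanged
const observe = ($, e, next) => {
  seen.push(e.text)
  return next(e)
}
// Rewrite: pass on a changed copy of the event
const rewrite = ($, e, next) => next({ ...e, text: e.text + '!' })
// Answer: return a result and never call next
const answer = () => 'answered by the mod'
// Stands in for Claude Code's own behavior
const builtIn = (e) => 'built-in saw ' + e.text

const rewritten = dispatch([observe, rewrite], {}, { text: 'hi' }, builtIn)
const answered = dispatch([observe, answer, rewrite], {}, { text: 'hi' }, builtIn)

console.log(rewritten) // built-in saw hi!
console.log(answered) // answered by the mod
```

In the second call, nothing after `answer` runs, because only `next` passes the event on.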

When you change the hooks module's code during an interactive `--plugin-dir` session, Claude Code hot-reloads the module. Each reload loads the module afresh and runs `register` again, so `calls` resets to `0` and `/tally` starts counting again. To keep a value across reloads, see [Keep state](/docs/en/plugins/mods/interface#keep-state).
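A minimal sketch of the reset, assuming a reload evaluates the file's top-level code again. The hypothetical `loadModule` function stands in for one evaluation of the module:

```javascript
// Hypothetical stand-in for evaluating register.js once
function loadModule() {
  // Plays the part of the top-level `let calls = 0`
  let calls = 0
  return {
    onToolCall: () => {
      calls += 1
    },
    tally: () => calls,
  }
}

let mod = loadModule()
mod.onToolCall()
mod.onToolCall()
const beforeReload = mod.tally()

// A reload creates a new `calls`, so the old count is gone
mod = loadModule()
const afterReload = mod.tally()

console.log(beforeReload, afterReload) // 2 0
```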

## Keep working on a mod

Once a mod loads, you can have Claude change it, check your code against the type definitions for your version, list the events and calls Claude Code finds in it, and test it.

### Change a mod with Claude

To change a mod you already have, start the session with `--plugin-dir` pointed at the mod's directory, so that what Claude writes loads in the same session:

```bash theme={null}
claude --plugin-dir ./first-mod
```

Then ask for the change, for example `add a /tally-reset command to this mod that sets the tally back to zero`. Claude edits the hooks module, runs `claude plugin validate`, and fixes what it reports.

A directory you load with `--plugin-dir` is a [protected path](/docs/en/permission-modes#protected-paths), so in `default` and `acceptEdits` modes you're asked to approve each of Claude's edits to the mod.

The mod reloads when Claude's turn ends, so you can try `/tally-reset` as soon as Claude finishes.
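Claude's edit may differ, but one way to add `/tally-reset` follows the same pattern as `/tally`. This sketch shows only the hooks involved. The reply text is an assumption, and everything after `register` is a hypothetical stand-in for Claude Code so the sketch runs on its own.

```javascript
let calls = 0

// In a real hooks module, write `export function register(on)`
function register(on) {
  on('session.start', async ($, e, next) => {
    await $.command.register({ name: 'tally-reset', description: 'Set the tally back to zero' })
    return next(e)
  })

  on('tool.call', async ($, e, next) => {
    calls += 1
    return next(e)
  })

  on('command.run', { command: 'tally-reset' }, async ($) => {
    calls = 0
    // Ask for a redraw so the spinner drops the old count
    $.ui.invalidate('ui.render')
    return { text: 'Tally reset to 0' }
  })
}

// Hypothetical stand-ins for Claude Code: keep one hook per event, ignore matchers
const hooks = {}
register((name, ...rest) => {
  hooks[name] = rest[rest.length - 1]
})
const registered = []
const fakeApi = {
  command: { register: async (command) => registered.push(command.name) },
  ui: { invalidate: () => {} },
}
const pass = async (e) => e

async function demo() {
  await hooks['session.start'](fakeApi, {}, pass)
  await hooks['tool.call'](fakeApi, {}, pass)
  const before = calls
  const reply = await hooks['command.run'](fakeApi, { command: 'tally-reset' }, pass)
  return { before, after: calls, text: reply.text }
}

const result = demo()
result.then((r) => console.log(r.before, r.after, r.text)) // 1 0 Tally reset to 0
```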

### Get type definitions for your version

When Claude Code loads a mod from `--plugin-dir` in an interactive session, or a mod [Claude wrote for you](#ask-claude-for-a-mod), it writes TypeScript declaration files into the mod's `.claude-plugin/types/` directory. They describe the exact events, mods API methods, and elements in the Claude Code version you're running, so your editor can autocomplete and type-check your hooks. The directory holds these files:

| Path | What it declares |
| :- | :- |
| `claude-code/index.d.ts` | Every event and its input and result, every mods API namespace and method, and the elements each surface can draw |
| `claude-code-tools/index.d.ts` | The built-in tools' inputs and results, so that checking `e.tool === 'Bash'` narrows `e` |
| `claude-code-mcp/index.d.ts` | The inputs of the session's MCP tools, updated when the mod hot-reloads with a server connected |
| `index.d.ts` in a directory named for a plugin | What that plugin adds to the mods API. There's one directory for each plugin your `plugin.json` lists under `dependencies`. |
| `tsconfig.json` | Compiler options that fit a hooks module |

If your mod has no `tsconfig.json` of its own, Claude Code adds one at the mod's root that extends the generated one, so your editor and `tsc -p ./first-mod` type-check the mod without more setup.
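This sketch shows the kind of check that narrows `e`. It assumes a tool call's inputs sit directly on the event, as in `{ tool: 'Bash', command: 'ls' }`, and that your editor types `e` from the generated declarations. The code after `register` is a hypothetical stand-in for Claude Code.

```javascript
const commands = []

// In a real hooks module, write `export function register(on)`
function register(on) {
  on('tool.call', async ($, e, next) => {
    // Assumption: inside this branch, `e` has the Bash tool's `command` field
    if (e.tool === 'Bash') {
      commands.push(e.command)
    }
    return next(e)
  })
}

// Hypothetical stand-in: capture the hook and fire two tool calls at it
let hook
register((name, fn) => {
  hook = fn
})
const pass = async (e) => e
const done = Promise.all([
  hook({}, { tool: 'Bash', command: 'ls' }, pass),
  hook({}, { tool: 'Read', file_path: 'README.md' }, pass),
])
done.then(() => console.log(commands.join(','))) // ls
```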

To look up an event or method, [search `claude-code/index.d.ts`](/docs/en/plugins/mods/reference#look-up) for its name, such as `'tool.call'`.

### Check what Claude Code reads from your mod

To see your mod the way Claude Code sees it, without running your code or starting a session, use `claude plugin validate`. It checks the manifest and runs the same static analysis on the hooks module's source that Claude Code runs when it loads a mod. In your shell, run it on the mod's directory:

```bash theme={null}
claude plugin validate ./first-mod
```

For `first-mod`, the output includes these lines:

```text theme={null}
  ❯ ./register.js hooks: session.start, tool.call, command.run{command=tally}, ui.render{component=Spinner}
  ❯ ./register.js calls: $.command.register, $.ui.invalidate

✔ Validation passed
```

The following table describes lines the output can include.

| Line | What it lists |
| :- | :- |
| `hooks:` | The events your module hooks, each with its filter in braces |
| `calls:` | The mods API methods your module calls |
| `env reads:`, `env writes:` | The environment variables your module reads or sets with `$.env` |
| `state reads:`, `state writes:` | The [`$.state`](/docs/en/plugins/mods/interface#keep-state) values your module reads or writes |
| `gating hook` | A hook that can refuse an action and whether it has a [`.catch` handler](/docs/en/plugins/mods/events#handle-a-hook-that-fails), as in `gating hook without .catch: tool.call` |

If an event you meant to handle is missing from the `hooks:` lines, static analysis didn't find that hook, and Claude Code won't call it.

Check each event name against [the types for your build](#get-the-types-for-your-build), because validation doesn't catch every typo. For example, `tool.calls` fails with `"tool.calls" is not an event`, but `tol.call` passes validation and the mod then doesn't load.
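One way to catch such a typo is to compare the `hooks:` lines with the events you meant to handle. The `missingHooks` helper is hypothetical, and the sketch reads output in the format shown for `first-mod`.

```javascript
// Hypothetical helper: returns the expected events that no `hooks:` line lists
function missingHooks(output, expected) {
  const marker = ' hooks: '
  const found = new Set()
  for (const line of output.split('\n')) {
    const at = line.indexOf(marker)
    if (at === -1) continue
    // Drop filters such as {command=tally}, leaving the event names
    const names = line.slice(at + marker.length).replace(/\{[^}]*\}/g, '')
    for (const name of names.split(',')) found.add(name.trim())
  }
  return expected.filter((name) => !found.has(name))
}

// Sample output with `tool.call` missing
const output = '  ❯ ./register.js hooks: session.start, command.run{command=tally}'
const missing = missingHooks(output, ['session.start', 'tool.call', 'command.run'])

console.log(missing.join(',')) // tool.call
```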

Follow these rules so that static analysis can find every hook and call:

* Write each mods API call in full: `$`, the namespace, then the method, as in `$.store.get('notes')`. Don't assign `$` or one of its namespaces to a variable, destructure it, or index it with a computed name. `const ui = $.ui` fails with `$.ui is used as a value`.
* Write the event name in each `on` call as a string literal, such as `'tool.call'`. A variable, or a loop over a list of names, fails with `the event name passed to on() is not a string literal`.
* Inside `register`, don't declare a second variable or parameter named `on`. Validation fails with `"on" is declared again (shadowed)`.
* Import only from files inside the plugin directory, by relative path. The one bare import allowed is `claude-code`, for types and a few helpers.
* Use `import` declarations at the top of the file, as in `import { name } from './file.js'`. A dynamic `import()` fails with `a dynamic import(); a hooks module imports its own files with an import declaration`.
* Write every file as an ES module, with `import` and not `require`
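The first two rules mostly affect code you would otherwise shorten with a loop or an alias. This sketch counts two events in a form that should satisfy them, with the failing forms in comments. The `events` counter is hypothetical, and the code after `register` stands in for Claude Code.

```javascript
let events = 0

// In a real hooks module, write `export function register(on)`
function register(on) {
  // Fails validation: for (const name of names) on(name, hook)
  // Instead, write one `on` call per event, each with a string literal
  on('session.start', async ($, e, next) => {
    events += 1
    return next(e)
  })

  on('tool.call', async ($, e, next) => {
    events += 1
    // Fails validation: const ui = $.ui
    // Instead, write the call in full
    $.ui.invalidate('ui.render')
    return next(e)
  })
}

// Hypothetical stand-ins for Claude Code
const hooks = {}
register((name, fn) => {
  hooks[name] = fn
})
const invalidated = []
const fakeApi = { ui: { invalidate: (what) => invalidated.push(what) } }
const pass = async (e) => e
const done = hooks['session.start'](fakeApi, {}, pass).then(() => hooks['tool.call'](fakeApi, {}, pass))
done.then(() => console.log(events, invalidated.join(','))) // 2 ui.render
```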

#### Pass `$` to your functions

You can pass `$`, the mods API, from a hook to these functions:

* A function declared at the top level of your hook's file
* The `read` and `update` functions that [`$.state`](/docs/en/plugins/mods/interface#keep-state) uses
* A function you import from another of your files and declare there with the `function` keyword, as in `export function loadNotes($) { ... }`. Requires Claude Code v2.1.299 or later. An imported arrow function fails with `a name bound to a function expression, outside the hook's own file`.

Passing `$` to a method or to a function defined inside the hook fails validation.
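A minimal sketch of the first case, a function declared at the top level of the hook's file. The `/notes` command is hypothetical and would also need registering in `session.start`. The sketch assumes `$.store.get` gives `undefined` or `null` for a missing key, and `fakeApi` stands in for the real mods API.

```javascript
// Declared at the top level, so a hook can pass `$` to it
async function loadNotes($) {
  // Assumption: a missing key gives undefined or null
  return (await $.store.get('notes')) ?? []
}

// In a real hooks module, write `export function register(on)`
function register(on) {
  // `notes` is a hypothetical command name
  on('command.run', { command: 'notes' }, async ($) => {
    const notes = await loadNotes($)
    return { text: notes.length + ' notes saved' }
  })
}

// Hypothetical stand-ins for Claude Code
let hook
register((name, matcher, fn) => {
  hook = fn
})
const fakeApi = (data) => ({ store: { get: async (key) => data[key] } })
const replies = Promise.all([hook(fakeApi({ notes: ['a', 'b'] })), hook(fakeApi({}))])
replies.then((all) => console.log(all.map((r) => r.text).join('; '))) // 2 notes saved; 0 notes saved
```

Moving `loadNotes` inside the hook would run the same way in plain JavaScript but fail validation.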

### Add a namespace to the mods API

To add a namespace to the mods API, return it from an [`engine.create`](/docs/en/plugins/mods/reference#other-mods) hook in your `register` function.

This hook adds `$.greeter.hello`:

```javascript theme={null}
on('engine.create', async ($, e, next) => {
  const api = await next(e)
  return { ...api, greeter: { hello: async ({ name }) => 'Hello, ' + name } }
})
```
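A sketch of calling the new method from a command hook. The `engine.create` hook adds `$.greeter.hello`, and `e.args` is the text typed after the command. The `/greet` command is hypothetical, and the code after `register` stands in for Claude Code.

```javascript
// In a real hooks module, write `export function register(on)`
function register(on) {
  on('engine.create', async ($, e, next) => {
    const api = await next(e)
    // Spreading `api` keeps the existing namespaces
    return { ...api, greeter: { hello: async ({ name }) => 'Hello, ' + name } }
  })

  // Hypothetical /greet command; e.args is the text typed after the command
  on('command.run', { command: 'greet' }, async ($, e) => {
    return { text: await $.greeter.hello({ name: e.args }) }
  })
}

// Hypothetical stand-ins for Claude Code
const hooks = {}
register((name, ...rest) => {
  hooks[name] = rest[rest.length - 1]
})

async function demo() {
  // `next` returns a base API that has only a ui namespace
  const api = await hooks['engine.create']({}, {}, async () => ({ ui: {} }))
  const reply = await hooks['command.run'](api, { command: 'greet', args: 'Ada' })
  return { namespaces: Object.keys(api), text: reply.text }
}

const result = demo()
result.then((r) => console.log(r.namespaces.join(','), r.text)) // ui,greeter Hello, Ada
```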

### Test the mod

You can write automated tests for a mod and run them from your shell with `claude plugin test`, with no session, sign-in, or network. A test fires the events your hooks handle and checks what the hooks did.

This test fires two tool calls, runs `/tally`, and checks that the reply counts both. Save it as `first-mod/tests/first-mod.test.ts`:

```typescript first-mod/tests/first-mod.test.ts theme={null}
import { expect, test } from 'claude-code/testing'

test('/tally reports the tool calls the mod has seen', async ($, on) => {
  // Answer each tool call in Claude Code's place, so no tool runs
  on('tool.call', () => ({ result: 'ok' }))

  // Fire two tool calls, which the mod's tool.call hook counts
  await $.tool.call({ tool: 'Bash', command: 'ls' })
  await $.tool.call({ tool: 'Read', file_path: 'README.md' })

  // Run /tally and check the text its hook returns
  const answer = await $.command.run({ command: 'tally', args: '' })
  expect(answer.text).toBe('Claude has made 2 tool calls since this mod loaded')
})
```

In your shell, run the tests from the `first-mod` directory:

```bash theme={null}
claude plugin test
```

The output names each test and whether it passed, with timings that vary from run to run:

```text theme={null}
tests/first-mod.test.ts:
(pass) /tally reports the tool calls the mod has seen [22.87ms]

 1 pass
 0 fail
Ran 1 test across 1 file. [0.19s]
```

[Test a mod](/docs/en/plugins/mods/test) covers stubbing a model call or the store, and testing timers and drawings.

## Share your mod

A mod is a plugin, so you version it in the manifest and people install and update it with the `/plugin` commands. How you share it depends on who it's for:

* **A few people**: send them the plugin's directory or a `.zip` of it. See [Share a plugin without a marketplace](/docs/en/plugins/publish#share-a-plugin-without-a-marketplace).
* **Your team**: list it in [your own marketplace](/docs/en/plugins/publish#publish-through-your-own-marketplace), such as a private repository with one directory for each plugin. To add that marketplace for everyone who works in a repository, [register it in the repository's settings](/docs/en/plugins/host-marketplace#register-the-marketplace-for-everyone-in-a-repository).
* **Your whole organization**: an administrator can [install your organization's mods](/docs/en/plugins/mods/admin#install-your-organizations-mods) through managed settings
* **Anyone**: make your marketplace's repository public, or [submit the plugin to Anthropic's directory](/docs/en/plugins/publish#submit-to-anthropics-directory), which accepts a mod only from [a Verified organization](https://claude.com/docs/directory/publish#prepare-for-review)

Before you share the mod, run `claude plugin validate` on its directory. Validation fails if the manifest's `name` is [reserved for Anthropic's own plugins](/docs/en/plugins/manifest-reference#name), such as one that starts with `claude-`.

## Next steps

* [Draw in the interface](/docs/en/plugins/mods/interface): open a pane, draw above the prompt, and add buttons and text fields
* [React to events](/docs/en/plugins/mods/events): hook tool calls, prompts, and turns
* [Use the mods API](/docs/en/plugins/mods/api): add commands and tools, call a model, and run work on a timer
* [Test a mod](/docs/en/plugins/mods/test): stub what Claude Code would answer, and test timers and drawings
* [Troubleshoot a mod](/docs/en/plugins/mods/troubleshoot): the reasons a mod does nothing, and the debug log
* [Read the source of built-in mods](/docs/en/plugins/mods/overview#read-the-source-of-built-in-mods): complete plugins, each with its hooks module and tests