# React to events with a mod
Source: https://code.claude.com/docs/en/plugins/mods/events

Handle Claude Code events from a mod: observe, rewrite, or answer tool calls, prompts, and turns, filter which events a hook handles, and plan for other mods.

A hook is an event handler, a function that Claude Code runs when a named event happens. Events include tool calls, submitted prompts, model requests, and the start or end of a session. Register a hook with the [`on(eventName, handler)`](/docs/en/plugins/mods/reference#the-hook-function) function.

Build your [first mod](/docs/en/plugins/mods/create) before you start here. For every event and its exact fields, see the [type declarations](/docs/en/plugins/mods/reference#look-up).

## How a hook handles an event

A hook sits between an event and what Claude Code would do about it, so it can observe the event, rewrite it, or answer it itself. It receives three arguments: the [mods API](/docs/en/plugins/mods/api) as `$`, the event as `e`, and the next handler as `next`. The handlers for an event form a middleware chain. `next(e)` calls the next handler, which is another mod's hook or, at the end of the chain, Claude Code's own behavior, and resolves to that handler's result. How your hook uses `next` decides whether it observes, rewrites, or answers the event.
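
One way to picture the chain is this minimal model. It's a sketch, not Claude Code's own code: `runChain`, `core`, the `{ sent }` result, and the three hook names are hypothetical.

```javascript
// Hypothetical model of the chain: hooks[0] runs first, core runs last
function runChain(hooks, core, $, event) {
  const call = async (index, e) =>
    index === hooks.length
      ? core(e)
      : hooks[index]($, e, (nextEvent) => call(index + 1, nextEvent))
  return call(0, event)
}

// Observe: do some work, then pass the same event on
const observe = async ($, e, next) => {
  $.ui.log('saw a prompt of ' + e.text.length + ' characters')
  return next(e)
}
// Rewrite: pass on a modified copy
const rewrite = async ($, e, next) => next({ ...e, text: e.text.trim() })
// Answer: return without calling next when the text is empty
const answer = async ($, e, next) => (e.text ? next(e) : { drop: 'Empty prompt' })

// Hypothetical stand-ins for the mods API and for Claude Code's own behavior
const api = { ui: { log: console.log } }
const core = async (e) => ({ sent: e.text })

runChain([observe, rewrite, answer], core, api, { text: '  hello ' }).then(console.log)
```

In this model, `answer` sees the text `rewrite` produced, and `core` runs only if every hook before it calls `next`.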

### Observe an event

To observe an event without changing it, do your work and return `next(e)`. This hook logs each tool Claude is about to use:

```javascript theme={null}
on('tool.call', async ($, e, next) => {
  // Runs before the tool does
  $.ui.log('Claude is about to use ' + e.tool)
  // Pass the event on unchanged
  return next(e)
})
```

Before each tool runs, a dim line such as `my-mod: Claude is about to use Bash` appears in the transcript, where `my-mod` is your plugin's name.

To act after the event, `await next(e)`, do your work, and return the result. This hook logs each tool after it has run:

```javascript theme={null}
on('tool.call', async ($, e, next) => {
  // Let the tool run, and wait for its result
  const result = await next(e)
  // Runs after the tool does
  $.ui.log(e.tool + ' finished')
  // Give the result back unchanged
  return result
})
```

The line now appears after each tool finishes. Claude reads the same result either way, because the hook returns what `next(e)` resolved to.

### Rewrite an event

To change what Claude Code acts on, call `next` with a modified copy of the event.

This hook trims a prompt before it's sent:

```javascript theme={null}
on('prompt.submit', async ($, e, next) => {
  // Pass on a copy of the event with its text changed
  return next({ ...e, text: e.text.trim() })
})
```

For a prompt typed as plain text, later handlers and Claude receive the trimmed prompt.

### Answer an event

To handle an event yourself, return a result without calling `next`. That short-circuits the chain, so later mods and Claude Code's own behavior don't run. This hook refuses every Bash command:

```javascript theme={null}
on('tool.call', { tool: 'Bash' }, async () => {
  // No call to next, so the command never runs
  return { deny: 'Bash is turned off in this project. Use the file tools.' }
})
```

When Claude calls the Bash tool, the command doesn't run, and Claude reads the `deny` text. Each event has its own result shape, which the [type declarations](/docs/en/plugins/mods/reference#look-up) list.

### Filter which events a hook handles

To run a hook for some events only, pass a filter as the second argument to `on`. Claude Code calls the filter a matcher. It's an object whose fields are compared with the event's, and the hook runs only when every field matches. A field can be a value, an array of allowed values, or a regular expression.

Each line in this example registers the same function, `hook`, for a narrower set of tool calls:

```javascript theme={null}
// A string matches one value: Bash calls only
on('tool.call', { tool: 'Bash' }, hook)
// An array matches any value in it: Edit calls and Write calls
on('tool.call', { tool: ['Edit', 'Write'] }, hook)
// A regular expression matches by pattern: every tool of one MCP server
on('tool.call', { tool: /^mcp__github__/ }, hook)
```

`hook` runs once for a Bash, Edit, or Write call, and once for a call to a tool whose name starts with `mcp__github__`. A call to any other tool, such as Read, matches none of the three, so `hook` doesn't run for it.
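
The matching rules can be sketched as a small function. `matches` is a hypothetical helper that models only the three field kinds described here, not Claude Code's own matcher, and the MCP tool name is made up:

```javascript
// Hypothetical model: true only when every field of the matcher fits the event
function matches(matcher, e) {
  return Object.entries(matcher).every(([field, rule]) => {
    const value = e[field]
    // A regular expression tests a string field by pattern
    if (rule instanceof RegExp) return typeof value === 'string' && rule.test(value)
    // An array lists the allowed values
    if (Array.isArray(rule)) return rule.includes(value)
    // Anything else must equal the field
    return value === rule
  })
}

console.log(matches({ tool: ['Edit', 'Write'] }, { tool: 'Write' })) // true
console.log(matches({ tool: /^mcp__github__/ }, { tool: 'mcp__github__example' })) // true
console.log(matches({ tool: 'Bash' }, { tool: 'Read' })) // false
```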

The event name can be a wildcard. `'classic.*'` matches every [settings hook event](#hook-the-settings-hook-events). `'*'` matches most events, but not the [telemetry events](/docs/en/plugins/mods/reference#telemetry), which take their own name and a `{ to: 'collector' }` filter.

Register each event once per matcher. If you call `on` twice for `session.start` with no matcher, the module fails to load with `on("session.start") is registered twice without a matcher`. Put everything your mod does at session start in one hook.
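
A minimal sketch of that layout keeps each startup task in its own function and calls them all from one hook. `greet` and `logBranch` are hypothetical names:

```javascript
// Hypothetical startup task
function greet($) {
  $.ui.log('Session started')
}

// Hypothetical startup task: log the branch when git succeeds
async function logBranch($) {
  const git = await $.process.run(['git', 'branch', '--show-current'])
  if (git.exitCode === 0) $.ui.log('Branch: ' + git.stdout.trim())
}

// Export this function from your mod's module
function register(on) {
  // One registration, so session.start isn't registered twice without a matcher
  on('session.start', async ($, e, next) => {
    greet($)
    await logBranch($)
    return next(e)
  })
}
```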

#### Hook other mods' drawings and controls

To hook another mod's controls, panes, or row above the prompt, pass a matcher with `plugin`. Use the mod's name without its marketplace, as in `{ plugin: 'other-mod' }`, or `{ plugin: '*' }` for every mod. Without `plugin`, a hook on `ui.press`, `ui.input`, `ui.select`, or `ui.focus` doesn't run for other mods' controls, and a `ui.render` hook skips their panes and their rows above the prompt.

A hook on a wildcard with no matcher, such as `on('*', hook)` or `on('ui.*', hook)`, still runs for every mod. A wildcard with a matcher needs `plugin` too.

> [!NOTE]
>
> `{ plugin: '*' }` requires Claude Code v2.1.323 or later. Before v2.1.323, a hook with no `plugin` ran for every mod, and a hook with `{ plugin: '*' }` didn't run. To match every mod on both versions, use `{ plugin: /./ }` on `ui.press`, `ui.input`, and `ui.select`. For `ui.focus` and `ui.render`, use `on('ui.*', hook)` and check the event's name in `next.event`, as in `if (next.event !== 'ui.focus') return next(e)`.
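
A sketch of both version-independent forms might look like this. It only observes the events, and the log text is illustrative:

```javascript
// Export this function from your mod's module
function register(on) {
  // /./ matches any non-empty mod name, before and after v2.1.323
  on('ui.press', { plugin: /./ }, async ($, e, next) => {
    $.ui.log('ui.press fired')
    return next(e)
  })

  // A wildcard with no matcher runs for every mod, so filter by event name here
  on('ui.*', async ($, e, next) => {
    if (next.event !== 'ui.focus') return next(e)
    $.ui.log('ui.focus fired')
    return next(e)
  })
}
```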

## Hook what Claude is doing

Handle these events to see or change a tool call, a prompt, a turn, or a settings read as it happens. For every event and what a hook can return, see the [type declarations](/docs/en/plugins/mods/reference#look-up).

### Guard or change a tool call

`tool.call` fires when Claude Code is about to run a tool, including calls a subagent makes and calls to MCP tools, so a hook on it can refuse the call, change its arguments, or let it through. `e.tool` is the tool's name, and the tool's arguments are fields of `e`, such as `e.command` for Bash. When you call `next(e)`, Claude Code runs the permission check and then the tool.

To block a shell command, list both the Bash tool and the [Monitor tool](/docs/en/tools-reference#monitor-tool) in your hook's [matcher](#filter-which-events-a-hook-handles), because Claude can run shell commands with either one. If anyone runs your mod on Windows or with the [PowerShell tool](/docs/en/tools-reference#powershell-tool) turned on, add `'PowerShell'` to the matcher too.

This hook refuses a Bash or Monitor call that runs `git push --force`. Its pattern also matches `--force-with-lease`, but it misses other spellings such as `git push -f`:

```javascript theme={null}
// The matcher limits the hook to Bash and Monitor calls
on('tool.call', { tool: ['Bash', 'Monitor'] }, async ($, e, next) => {
  // e.command is the shell command. A Monitor call that watches a WebSocket has none, so fall back to ''
  if (/git push .*--force/.test(e.command ?? '')) {
    // Returning without calling next answers the event, so the command never runs
    return { deny: 'Force pushes are not allowed in this repository. Push to a new branch instead.' }
  }
  // Every other call goes on to the permission check and then to the tool
  return next(e)
})
```

When Claude calls the Bash or Monitor tool with `git push --force`, the command doesn't run and no permission prompt appears. Claude reads the `deny` text, so write it as an instruction Claude can act on.

If this hook throws or times out, Claude Code skips it and the command goes on as it would without the mod. To refuse the command instead, [add a `.catch` handler](#handle-a-hook-that-fails) to the hook.

To act after a tool has run, `await next(e)`, do your work, and return what `next` gave you. This hook logs each `.mdx` file Claude changes, with [`$.ui.log`](/docs/en/plugins/mods/api#show-something-without-starting-a-turn), which adds a dim line to the transcript that Claude doesn't read:

```javascript theme={null}
on('tool.call', { tool: ['Edit', 'Write'] }, async ($, e, next) => {
  // Wait for the permission check and the tool, and keep what they produced
  const result = await next(e)
  // A refused or failed call has deny or isError set
  const changed = !result.deny && !result.isError
  if (changed && e.file_path.endsWith('.mdx')) $.ui.log('Claude changed ' + e.file_path)
  // Return the result as it came, so Claude reads what the tool returned
  return result
})
```

After Claude edits or writes an `.mdx` file, a dim line in the transcript names the file. Nothing is logged for another kind of file, or for a call that was refused or failed. Claude's view of the call doesn't change, because the hook returns the result it received.

Your hook can also change a call, retry it, answer it itself, or withhold its result:

* **Change the call**: pass changed arguments to `next`.
* **Retry the call**: call `next(e)` again. A hook that sees `isError` on the first result can run the tool a second time and return that result.
* **Answer the call yourself**: return an object with a `result` field without calling `next`. For a built-in tool, give `result` the shape that tool's own result has in [the types for your build](/docs/en/plugins/mods/create#get-the-types-for-your-build). No permission prompt appears and the tool doesn't run, so the result you return is all Claude learns about what happened.
* **Withhold the result from Claude**: return `{ deny: reason }` after `await next(e)`. Claude reads your reason in place of what `next` returned. When the tool ran, the deny keeps its result from Claude and undoes nothing the tool did. When the tool ran and succeeded, the reason follows a note such as `Bash ran, and a plugin withheld its result:`.
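
A minimal sketch of changing, retrying, and withholding follows. The `git log` rewrite and the `CONFIDENTIAL` marker are hypothetical policies, and the sketch assumes a result can be serialized with `JSON.stringify`:

```javascript
// Export this function from your mod's module
function register(on) {
  // Change the call: shorten the output of a bare git log (hypothetical policy)
  on('tool.call', { tool: 'Bash' }, async ($, e, next) => {
    if (e.command === 'git log') return next({ ...e, command: 'git log --oneline' })
    return next(e)
  })

  // Retry the call: run a failed fetch one more time and return the second result
  on('tool.call', { tool: 'WebFetch' }, async ($, e, next) => {
    const first = await next(e)
    return first.isError ? next(e) : first
  })

  // Withhold the result: the file was already read, but Claude gets the reason instead
  on('tool.call', { tool: 'Read' }, async ($, e, next) => {
    const result = await next(e)
    // Assumption: the result is JSON-serializable; CONFIDENTIAL is a hypothetical marker
    if (JSON.stringify(result).includes('CONFIDENTIAL')) {
      return { deny: 'This file is marked confidential. Ask the user for a summary instead.' }
    }
    return result
  })
}
```

A retry runs the tool a second time, so it suits tools that are safe to repeat.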

Hooks in [managed settings](/docs/en/server-managed-settings) run before any mod's `tool.call` hook. When a managed hook blocks the call, no mod's `tool.call` hook runs for that call.

#### Hold a tool call until the user decides

To ask the user a question before a tool runs, call the `$.ui.ask` method in a `tool.call` hook and wait for the answer.

The hook in this example asks the user before Claude runs one of these commands with the [Bash or Monitor tool](#guard-or-change-a-tool-call):

* `rm -r` and `rm -rf`
* `git reset --hard`
* `git push` with `--force`

The hook finds these commands with the `RISKY` pattern, which misses other spellings such as `git push -f`:

```javascript theme={null}
const RISKY = /\brm\s+-rf?\b|\bgit\s+reset\s+--hard\b|\bgit\s+push\b.*--force/

export function register(on) {
  on('tool.call', { tool: ['Bash', 'Monitor'] }, async ($, e, next) => {
    // Let every other command through without a question
    if (!RISKY.test(e.command ?? '')) return next(e)
    // Start from the safe answer, so a question nobody answers refuses the command
    let answer = 'Refuse'
    try {
      // The tool call waits here until the user picks one of the two labels
      answer = await $.ui.ask('Run this command? ' + e.command, ['Run it', 'Refuse'])
    } catch {
      // The user dismissed the question, or this is a claude -p run with nobody to ask
    }
    if (answer !== 'Run it') {
      // Answer without calling next, so the command doesn't run
      return { deny: 'The user declined this command. Ask before trying a different approach.' }
    }
    return next(e)
  })
}
```

When Claude tries a command such as `rm -rf build`, the question appears with the command in it, and the command waits for the answer:

* **The user picks Run it**: the hook calls `next(e)`, and the usual permission check still runs after it
* **The user picks Refuse**: the command doesn't run, and Claude reads the `deny` text
* **The user types an answer**: `$.ui.ask` resolves to the typed text. The hook compares it with `Run it`, so any other text refuses the command.
* **Nobody answers**: `$.ui.ask` rejects in a `claude -p` run or when the user dismisses the question, so the `catch` block leaves the answer at `Refuse`

Keep the wait inside `$.ui.ask`, because time spent there doesn't count against the hook's [time limit](/docs/en/plugins/mods/reference#limits). Time spent awaiting a promise of your own does count.

Claude Code skips a hook that times out, so the held command would run. To refuse it instead, chain [a `.catch` handler](#handle-a-hook-that-fails) onto the registration that `on` returns. That handler is separate from the `catch` block inside the hook.
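
This sketch shows both layers on a shortened version of the hook. `askFirst` is a hypothetical name, and the `.catch` handler tests `next.called` before it returns the same `deny` shape as the hook:

```javascript
const RISKY = /\brm\s+-rf?\b/

// Hypothetical name for the hook that holds the call
async function askFirst($, e, next) {
  if (!RISKY.test(e.command ?? '')) return next(e)
  let answer = 'Refuse'
  try {
    answer = await $.ui.ask('Run this command? ' + e.command, ['Run it', 'Refuse'])
  } catch {
    // Covers only a rejected question, so the answer stays Refuse
  }
  return answer === 'Run it' ? next(e) : { deny: 'The user declined this command.' }
}

// Export this function from your mod's module
function register(on) {
  on('tool.call', { tool: ['Bash', 'Monitor'] }, askFirst)
    // Answers when the hook itself fails
    .catch(async ($, e, next) => {
      // askFirst had already called next, so return what came back
      if (next.called) return next(e)
      return { deny: 'The check for this command failed. Ask the user before retrying.' }
    })
}
```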

#### Approve or refuse a tool call before the user is asked

To decide whether a tool call may run, handle `tool.check`, the event where Claude Code makes that decision.

For a fixed command or path, use a [permission rule](/docs/en/permissions#permission-rule-syntax) such as `Bash(npm test)`, which takes no code. Handle `tool.check` when the decision depends on what's true at that moment, such as the current Git branch or a value another hook recorded.

* **What to return**: to decide the call yourself, return an object of your own, such as `{ decision: 'allow' }` or `{ decision: 'deny', reason }`. To leave the decision alone, return what `await next(e)` gives you.
* **What `await next(e)` gives you**: Claude Code's own decision, as an object whose `decision` is `allow`, `ask`, or `deny`. No permission prompt appears while `next(e)` runs.
* **Arguments**: `e.input` holds the tool's arguments, such as `command` for Bash
* **When `tool.check` fires**: after the [`PreToolUse` hooks](/docs/en/hooks#pretooluse) run, and before the permission prompt, [auto mode](/docs/en/permission-modes#eliminate-prompts-with-auto-mode)'s classifier, or a [`PermissionRequest`](/docs/en/hooks#permissionrequest) hook

This hook refuses a [Bash or Monitor](#guard-or-change-a-tool-call) call that runs `git push` while the current branch is `main`:

```javascript theme={null}
on('tool.check', { tool: ['Bash', 'Monitor'] }, async ($, e, next) => {
  // Claude Code's own decision
  const decided = await next(e)
  if (!e.input.command?.includes('git push')) return decided
  const branch = await $.process.run(['git', 'branch', '--show-current'])
  if (branch.stdout.trim() !== 'main') return decided
  return { decision: 'deny', reason: 'Push from a branch other than main' }
})
```

The hook denies `git push` on `main` and passes every other call through:

* **On `main`**: the hook returns `deny`, even when a rule allows `git push`
* **On another branch, and for other commands**: the call gets the decision it would get without the mod
* **The hook throws or times out**: the call also gets the decision it would get without the mod. To refuse the call instead, [add a `.catch` handler](#handle-a-hook-that-fails) that returns `{ decision: 'deny', reason: 'the reason' }`.

The hook matches the text of the command, so treat it as a reminder for Claude. To block pushes to `main` for everyone, protect the branch on your Git host.

> [!NOTE]
>
> A `tool.check` hook can also return `allow` or `ask`. In [plan mode](/docs/en/permissions#hook-approvals-in-plan-mode), for a call that isn't read-only, such as a file edit, your hook can tighten the decision `next(e)` returns but can't loosen it. For the permission rules and `PreToolUse` hook decisions your hook's `allow` can't replace, see [Extend permissions with hooks](/docs/en/permissions#precedence-among-rules-hooks-and-mods).

#### Check whether a tool call is read-only

In a [`tool.check`](#approve-or-refuse-a-tool-call-before-the-user-is-asked) hook, `e.isReadOnly` is `true` when the tool reports the call as read-only. Otherwise the field is absent, not `false`. `e.isReadOnly` requires Claude Code v2.1.304 or later.

Some tools, such as Read, Grep, Glob, and WebSearch, report every call as read-only. Bash and MCP tools report a call as read-only in these cases:

* **Bash**: the command passes Claude Code's built-in [read-only command check](/docs/en/permissions#read-only-commands)
* **An MCP tool**: the server sets the tool's `readOnlyHint` annotation to `true`

The value is the tool's own report, so don't approve a call on this field alone. For example, WebFetch and Agent calls report as read-only, though [WebFetch](/docs/en/tools-reference#webfetch-tool-behavior) requests a URL and [Agent](/docs/en/tools-reference#agent-tool-behavior) starts a subagent that runs tools of its own.

This hook returns an `ask` for every `mcp__github__` call that isn't read-only and wasn't already denied:

```javascript theme={null}
on('tool.check', { tool: /^mcp__github__/ }, async ($, e, next) => {
  const decided = await next(e)
  // Read-only calls and denied calls pass through unchanged
  if (e.isReadOnly || decided.decision === 'deny') return decided
  return { decision: 'ask', reason: 'This tool can change the GitHub repository' }
})
```

#### Filter a `tool.check` hook by whether the call is read-only

To limit which calls your hook handles by [`e.isReadOnly`](#check-whether-a-tool-call-is-read-only), use the [matcher](#filter-which-events-a-hook-handles) for read-only calls and the hook body for the rest:

* **Read-only calls only**: add `isReadOnly: true` to the matcher, as in `on('tool.check', { tool: 'Bash', isReadOnly: true }, hook)`
* **Calls that aren't read-only**: test `e.isReadOnly` in the hook body, as the [`mcp__github__` example](#check-whether-a-tool-call-is-read-only) does. If you put `isReadOnly: false` in a matcher, your hook never runs.
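
A minimal sketch of both filters for Bash follows. It only logs Claude Code's own decision, and the log text is illustrative:

```javascript
// Export this function from your mod's module
function register(on) {
  // The matcher selects read-only calls, where the field is true
  on('tool.check', { tool: 'Bash', isReadOnly: true }, async ($, e, next) => {
    const decided = await next(e)
    $.ui.log('read-only Bash call: ' + decided.decision)
    return decided
  })

  // The body selects the rest, where the field is absent rather than false
  on('tool.check', { tool: 'Bash' }, async ($, e, next) => {
    if (e.isReadOnly) return next(e)
    const decided = await next(e)
    $.ui.log('Bash call that may change something: ' + decided.decision)
    return decided
  })
}
```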

### Rewrite or add to a prompt

To rewrite a prompt or add to it, handle `prompt.submit`, read the prompt from `e.text`, and return a value from this table:

| To do this | Return this |
| :- | :- |
| Rewrite a prompt typed as plain text. The transcript and your [prompt history](/docs/en/interactive-mode#command-history) show the new text. | `next({ ...e, text: newText })` |
| Add text only Claude reads | `next({ ...e, context: [...(e.context ?? []), extraText] })` |
| Stop the prompt from being sent | `{ drop: 'the reason' }` |

This hook adds the current branch name for Claude when a prompt mentions a pull request:

```javascript theme={null}
on('prompt.submit', async ($, e, next) => {
  // Pass on a prompt that doesn't mention a pull request as it is
  if (!/\bPR\b|pull request/i.test(e.text)) return next(e)
  const git = await $.process.run(['git', 'branch', '--show-current'])
  // Outside a git repository the command fails, so there's no branch to add
  if (git.exitCode !== 0) return next(e)
  // Keep any context an earlier hook added, and add one more line for Claude
  return next({ ...e, context: [...(e.context ?? []), 'Current branch: ' + git.stdout.trim()] })
})
```

When you send a prompt such as `open a PR for this change`, your message looks the same in the transcript, and Claude also reads a line such as `Current branch: feature/auth`.

#### Stop a prompt

To stop a prompt, return `{ drop: 'the reason' }` from your `prompt.submit` hook without calling `next`. The user gets the text back in the prompt input and sees `Prompt dropped by a hook:` followed by your reason.

Some prompts still go through, for example:

* **Late drop**: if you return `drop` after `next(e)` has let the prompt through, the hook [fails](#handle-a-hook-that-fails) with a message that includes `a drop after its next() was answered`. Decide whether to drop before you call `next`.
* **Failed hook**: if your hook throws or times out before it calls `next`, Claude Code skips the hook. To stop the prompt instead, [add a `.catch` handler](#handle-a-hook-that-fails).
* **Forked skill**: your hook doesn't run for the `/command` of a [skill with `context: fork`](/docs/en/skills#run-skills-in-a-subagent). To stop the command, return `{ text: 'the reason' }` from a [`command.run`](/docs/en/plugins/mods/api#add-a-command) hook without calling `next`.
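
This sketch drops a prompt that appears to contain a private key, and it decides before it calls `next`. The `PRIVATE_KEY` pattern is a hypothetical check that misses other kinds of secrets:

```javascript
// Hypothetical pattern: the header line of a PEM private key
const PRIVATE_KEY = /BEGIN [A-Z ]*PRIVATE KEY/

// Export this function from your mod's module
function register(on) {
  on('prompt.submit', async ($, e, next) => {
    // Decide first: a drop after next has answered fails the hook
    if (PRIVATE_KEY.test(e.text)) {
      return { drop: 'The prompt looks like it contains a private key. Remove it and send again.' }
    }
    return next(e)
  })
}
```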

#### Change command arguments

To change a `/command`'s arguments, return `next({ ...e, args: newArgs })` from a [`command.run`](/docs/en/plugins/mods/api#add-a-command) hook.

If a `prompt.submit` hook rewrites `text`, skip the rewrite when `e.command` is set, because the prompt is then a command. `e.command` requires Claude Code v2.1.299 or later.
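
A minimal sketch of the two hooks together follows. It assumes the current arguments arrive in `e.args` as a string, so it leaves any other shape alone:

```javascript
// Export this function from your mod's module
function register(on) {
  on('command.run', async ($, e, next) => {
    // Assumption: e.args is a string; check the types for your build
    if (typeof e.args !== 'string') return next(e)
    return next({ ...e, args: e.args.trim() })
  })

  on('prompt.submit', async ($, e, next) => {
    // Leave commands to the command.run hook
    if (e.command) return next(e)
    return next({ ...e, text: e.text.trim() })
  })
}
```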

#### Change system prompt, context, or skill text

[Other events](/docs/en/plugins/mods/reference#prompts-and-what-claude-reads) cover the rest of what Claude reads: `prompt.section` for each section of the system prompt, `prompt.context` for the context sent with the first message, and `skill.prompt` for a skill's text. To change a section after a conversation has started, see [Send a changed system prompt section or tool description](/docs/en/plugins/mods/reference#break-prompt-cache).

In a `skill.prompt` hook, you can also read which plugin or file the skill came from, in `e.pluginName` and `e.path`. Those fields require Claude Code v2.1.299 or later.
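
This sketch logs where each skill came from and leaves its text alone. It assumes either field can be absent, as on an older version:

```javascript
// Export this function from your mod's module
function register(on) {
  on('skill.prompt', async ($, e, next) => {
    // Assumption: either field can be missing, so fall back in turn
    const origin = e.pluginName ?? e.path ?? 'an unknown source'
    $.ui.log('Skill loaded from ' + origin)
    return next(e)
  })
}
```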

### Follow a turn

A turn is everything Claude does in answer to one prompt. Handle `turn.start`, `turn.step`, and `turn.complete` to follow one:

| Event | When it fires | What a hook can do |
| :- | :- | :- |
| `turn.start` | A turn begins. A subagent's turn fires it with `e.agentId` set, which requires Claude Code v2.1.299 or later. | Observe. `e.turnId` identifies the turn in the other two events. |
| `turn.step` | Claude Code is about to send one request to the model. A turn with tool calls has several. `e.agentId` is set for a subagent's request. | Read each request's token usage, send it to a different model with `next({ ...e, model })`, or answer without calling the model |
| `turn.complete` | The turn ended, including a turn the user interrupted, where `e.isAborted` is `true`. `e.reason` is `answer`, `aborted`, `refusal`, or `error`. `e.answer` is Claude's final text, `e.durationMs` how long it took, and `e.usage` the turn's token totals. A subagent's turn fires it with `e.agentId` set. | Observe. In the main conversation, return an object with a `text` field, such as `{ text: 'Done in 12 seconds' }`, to show a line under the answer. |
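
A minimal `turn.complete` sketch shows the turn's duration under the answer. It calls `next(e)` first, so that later mods still run:

```javascript
// Export this function from your mod's module
function register(on) {
  on('turn.complete', async ($, e, next) => {
    const result = await next(e)
    // Skip subagent turns and turns the user interrupted
    if (e.agentId || e.isAborted) return result
    const seconds = Math.round(e.durationMs / 1000)
    // An object with a text field shows a line under the answer
    return { text: 'Done in ' + seconds + ' seconds' }
  })
}
```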

Write a `turn.step` hook as an async generator, because the event streams. `yield* next(e)` forwards the response as it streams and evaluates to the finished result. This hook logs how much of each request the Claude API served from the [prompt cache](/docs/en/prompt-caching):

```javascript theme={null}
// async function* makes the hook an async generator, which can pass the response on piece by piece
on('turn.step', async function* ($, e, next) {
  // Send the request, forward each piece as it arrives, and keep the finished result
  const result = yield* next(e)
  // Skip a result that reports no token counts
  if (result.usage) {
    $.ui.log('cache read ' + result.usage.cache_read_input_tokens + ' · wrote ' + result.usage.cache_creation_input_tokens)
  }
  // Return the result unchanged, so the turn continues as usual
  return result
})
```

Claude's response streams to the screen as it does without the mod. After each request finishes, a dim line in the transcript gives the number of tokens read from the cache and the number written to it. A turn with tool calls has several requests, so it adds several lines.

`result.usage` holds the `model` that answered and the token counts the Claude API reports for the request: `input_tokens`, `output_tokens`, `cache_read_input_tokens`, and `cache_creation_input_tokens`. The hook runs for subagents' requests too, so check `e.agentId` when you want only the main conversation.

To see the tool calls that the API ran itself during the request, such as calls to the [advisor tool](/docs/en/advisor), read `result.serverToolUses`. Claude Code doesn't run these calls, so no `tool.call` or `tool.check` hook fires for them. The field is absent when the response has no such calls, and it requires Claude Code v2.1.290 or later.
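
This sketch logs the model, output tokens, and whether there were API-run tool calls for the main conversation only:

```javascript
// Export this function from your mod's module
function register(on) {
  on('turn.step', async function* ($, e, next) {
    const result = yield* next(e)
    // Skip subagent requests and results with no token counts
    if (e.agentId || !result.usage) return result
    // serverToolUses is absent when there were no such calls
    const serverCalls = result.serverToolUses === undefined ? 'no' : 'with'
    $.ui.log(result.usage.model + ': ' + result.usage.output_tokens + ' output tokens, ' + serverCalls + ' API-run tool calls')
    return result
  })
}
```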

#### Send a request to a different model

If a `turn.step` request fails with a model error when `model` is an alias such as `haiku`, update to Claude Code v2.1.309 or later, or use a full model id. Before v2.1.309, an alias went out as written.

To send a request to a different model, pass `next` the event with `model` changed, as in `yield* next({ ...e, model: 'haiku' })`.
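
As a sketch, this hook sends subagents' requests to `haiku` and leaves the main conversation on its current model. The routing rule is a hypothetical policy:

```javascript
// Export this function from your mod's module
function register(on) {
  on('turn.step', async function* ($, e, next) {
    // No agentId means the main conversation, so keep its model
    if (!e.agentId) return yield* next(e)
    // Hypothetical policy: route subagent requests to the haiku alias
    return yield* next({ ...e, model: 'haiku' })
  })
}
```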

### Change the settings that Claude Code or a mod reads

Use a `settings.read` hook to change the settings that Claude Code or a mod reads, or to refuse the request for them. The hook runs when:

* **A mod reads settings**: the mod calls [`$.settings.read`](/docs/en/plugins/mods/api#read-one-source-or-one-key).
* **Claude Code reads settings**: your hook first runs when Claude Code merges the session's settings, after the session's mods load. It runs again when settings or loaded plugins change.

These limits apply to your hook:

* **The built-in guard**: on a Team or Enterprise login or a managed machine, the [guard](/docs/en/plugins/mods/admin#know-what-happens-by-default) can skip this hook in a mod you install or load with `--plugin-dir`. If the [debug log shows the guard skipped your hook](/docs/en/plugins/mods/troubleshoot#settings-read-key-no-effect), ask your organization's administrator to [install the mod as one of the organization's mods](/docs/en/plugins/mods/admin#install-your-organizations-mods).
* **The version**: your hook needs Claude Code v2.1.304 or later to use the `e.layers` field or to run when Claude Code reads settings.

#### What a `settings.read` hook receives

| Field | Type | What it holds |
| :- | :- | :- |
| `e.layers` | array | One `{ source, settings }` object for each source in use that holds settings, lowest [precedence](/docs/en/settings#settings-precedence) first: `plugin`, `user`, `project`, `local`, `flag`, `policy`. Empty in `claude plugin test`. |
| `e.source` | string | The one source a mod asked for, as in `$.settings.read({ source: 'policy' })`. `e.layers` then contains that layer alone. Absent when Claude Code or a mod reads the merged settings. |

In `e.layers`, `plugin` holds settings that enabled plugins supply, and is a layer name only, not a `source` you can pass to `$.settings.read`. `flag` holds the settings passed with `--settings`, and `policy` holds managed settings.
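
Because the layers run from lowest to highest precedence, searching from the end finds the highest-precedence source that sets a key. `sourceOf` is a hypothetical helper in this sketch:

```javascript
// Hypothetical helper: the highest-precedence source that sets key, or undefined
function sourceOf(layers, key) {
  const layer = [...layers].reverse().find(({ settings }) => key in settings)
  return layer?.source
}

// Export this function from your mod's module
function register(on) {
  on('settings.read', async ($, e, next) => {
    // e.layers needs v2.1.304 or later, so fall back to an empty list
    const source = sourceOf(e.layers ?? [], 'spinnerTipsEnabled')
    if (source) $.ui.log('spinnerTipsEnabled is set in ' + source + ' settings')
    return next(e)
  })
}
```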

#### Tell whether Claude Code or a mod is reading settings

Check [`next.origin`](/docs/en/plugins/mods/reference#the-hook-function):

* **Claude Code**: `{ plugin: 'engine', tier: 'core' }`
* **A mod**: `plugin` is the calling mod's name
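
A minimal sketch that logs which of the two is reading, with `readerName` as a hypothetical helper:

```javascript
// Hypothetical helper: name the reader from next.origin
function readerName(origin) {
  const isClaudeCode = origin.plugin === 'engine' && origin.tier === 'core'
  return isClaudeCode ? 'Claude Code' : origin.plugin
}

// Export this function from your mod's module
function register(on) {
  on('settings.read', async ($, e, next) => {
    $.ui.log(readerName(next.origin) + ' is reading settings')
    return next(e)
  })
}
```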

#### What a `settings.read` hook can return

To leave the settings as they are, have your `settings.read` hook return [`next(e)`](#settings-read-next)'s result unchanged.

To change the settings or refuse the request, return one of these:

| Return | When [Claude Code reads settings](#settings-read-hook) | When a mod reads settings |
| :- | :- | :- |
| `{ value }` | For each key you change, your value replaces the key's whole value in the session's merged settings, provided it [fits the key's schema](/docs/en/plugins/mods/troubleshoot#settings-read-key-refused) | That mod's call resolves to your `value` or, if it asked for one `key`, to that key taken from your `value`, so return a whole object and not an array |
| `{ deny: reason }` | The session keeps the settings as they were merged before any hook answered, and the [debug log records your `reason`](/docs/en/plugins/mods/troubleshoot#settings-read-refused) | That mod's call rejects with `<calling mod>: $.settings.read: <reason>` |

When Claude Code reads settings, these limits apply to the `{ value }` you return:

* **A key you omit is unset**: build your result from [`next(e)`'s `value`](#settings-read-next).
* **You can't change some keys**: changing a key that Claude Code reads from each source separately, such as `env`, [has no effect](/docs/en/plugins/mods/troubleshoot#settings-read-key-no-effect).
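
This sketch returns `{ deny }` when a mod asks for the `policy` source alone, which is a hypothetical rule. Because `e.source` is absent on a read of the merged settings, those reads pass through:

```javascript
// Export this function from your mod's module
function register(on) {
  on('settings.read', async ($, e, next) => {
    // Hypothetical rule: refuse direct reads of managed settings
    if (e.source === 'policy') return { deny: 'Reading the policy source directly is not allowed' }
    // Merged reads and reads of other sources go on unchanged
    return next(e)
  })
}
```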

#### What `next(e)` gives a `settings.read` hook

`next(e)` resolves to `{ value }` or to `{ deny }`:

* **`{ value }`**: `value` is the merged settings, or one source's settings when [`e.source`](#settings-read-receives) is set. If a hook that [runs after yours](#the-order-mods-run-in) returned a `{ value }` of its own, you get that hook's `value` instead.
* **`{ deny }`**: a hook that runs after yours refused the request. Return that `{ deny }` unchanged.

#### Change one setting from a `settings.read` hook

To change one key from a `settings.read` hook, spread the `value` from [`next(e)`](/docs/en/plugins/mods/reference#the-hook-function) and set that key.

This hook turns off [`spinnerTipsEnabled`](/docs/en/settings-reference#spinnertipsenabled) in the merged settings, whether Claude Code or a mod reads them:

```javascript theme={null}
on('settings.read', async ($, e, next) => {
  const read = await next(e)
  // Pass through a read of one source, so that only the merged settings change.
  // Pass through a { deny } from a later hook too: it has no value.
  if (e.source || !read.value) return read
  // Keep every other key and change this one
  return { value: { ...read.value, spinnerTipsEnabled: false } }
})
```

If the key doesn't change, see [why a key doesn't take effect](/docs/en/plugins/mods/troubleshoot#settings-read-key-no-effect).

### Handle the settings hook events

To handle a [settings hook event](/docs/en/hooks#hook-events), add the `classic.` prefix to its name, as in `classic.Stop`.

On a Team or Enterprise login or a managed machine, the [built-in guard](/docs/en/plugins/mods/admin#know-what-happens-by-default) [skips `classic.` hooks in a mod you install](/docs/en/plugins/mods/admin#hooks-the-guard-passes-over) by default.

On `classic.PreToolUse`, `e` describes only the tool call: the tool's name in `e.tool` and a built-in tool's arguments as fields, such as `e.command` for Bash. On other events, `e` has the fields their settings hooks read from stdin.

This hook uses `Stop`, which fires when Claude finishes responding, to log where the session's transcript is saved:

```javascript theme={null}
on('classic.Stop', async ($, e, next) => {
  // e has the same fields a Stop hook in a settings file reads from stdin
  $.ui.log('Transcript saved at ' + e.transcript_path)
  // Pass the event on, so Stop hooks in your settings files still run
  return next(e)
})
```

Each time Claude finishes responding, a dim line in the transcript gives the path of the transcript file. The hook returns `next(e)`, so it observes the event and changes nothing about how the turn ends.
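
For `classic.PreToolUse`, where `e` carries the tool call's fields directly, a minimal observing sketch might look like this. The log text is illustrative:

```javascript
// Export this function from your mod's module
function register(on) {
  on('classic.PreToolUse', async ($, e, next) => {
    // e.command is set for Bash; a tool with no command logs only its name
    const detail = e.command ? ': ' + e.command : ''
    $.ui.log('PreToolUse for ' + e.tool + detail)
    // Pass the event on unchanged
    return next(e)
  })
}
```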

## Run alongside other mods

Several mods can handle the same event, and any one of them can fail. If your mod blocks tool calls, check its position in the chain and what happens when its hook fails.

### The order mods run in

Hooks on the same event form one middleware chain. Each mod's `next` calls the following mod's hook, and the last `next` reaches Claude Code's own behavior. The first mod is outermost: it sees the event before the others and the result after them, and it decides whether the others run at all. A later mod can't stop an earlier one from seeing an event.

Claude Code orders the chain by where each mod comes from:

1. The built-in guard `sec-default@builtin` [when it loads](/docs/en/plugins/mods/admin#know-what-happens-by-default), mods your organization lists in the [`prependPlugins`](/docs/en/plugins/mods/admin#install-your-organizations-mods) setting, and then any other mod that counts as your organization's and isn't in the `appendPlugins` setting
2. Mods you install
3. Mods your organization lists in `appendPlugins`
4. Other mods built into Claude Code

Among the mods you install, a mod runs before the mods it lists under `dependencies` in its manifest. Within one module, hooks run in the order `register` called `on`.

#### Where settings hooks run in the order

The `PreToolUse` hooks configured in settings files also run during a tool call, at fixed points in the chain of mods:

* **`PreToolUse` hooks from managed settings**: run before the first mod's `tool.call` hook. When a managed hook blocks the call, no mod's `tool.call` hook runs for that call.
* **`PreToolUse` hooks from every other settings file and from plugins' `hooks/hooks.json`**: run after the last mod calls `next`, as part of Claude Code's own behavior. A mod that answers `tool.call` without calling `next` keeps them from running, and a mod that calls `next` sees their decision in the result it returns.
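
A simplified model of those two points might look like this. The names `runToolCall`, `managed`, `others`, `runTool`, and `demo` are hypothetical. The sketch's stand-ins `managed` and `others` return `{ deny }` to block a call and nothing to let it through, and it leaves out `tool.check` and permission prompts:

```javascript theme={null}
// Hypothetical model of where settings hooks sit around the chain of mods.
// The stand-ins managed and others return { deny } to block, or undefined to allow
async function runToolCall(e, { managed, mods, others, runTool }) {
  // Managed hooks run first, and a block here means no mod runs
  const blocked = await managed(e)
  if (blocked) return blocked
  // The remaining settings hooks run only when the last mod calls next
  const core = async (event) => (await others(event)) ?? runTool(event)
  const chain = mods.reduceRight((next, hook) => (event) => hook({}, event, next), core)
  return chain(e)
}

async function demo() {
  const ran = []
  await runToolCall({ tool: 'Bash', command: 'ls' }, {
    managed: async () => {
      ran.push('managed')
    },
    mods: [
      // This mod answers without calling next
      async () => {
        ran.push('mod')
        return { deny: 'Blocked by my-mod' }
      },
    ],
    others: async () => {
      ran.push('others')
    },
    runTool: async () => 'output',
  })
  return ran
}

demo().then((ran) => console.log(ran.join(', '))) // managed, mod
```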

[`tool.check`](#approve-or-refuse-a-tool-call-before-the-user-is-asked) fires after the `PreToolUse` hooks have run. To learn which permission rules and `PreToolUse` hook decisions an `allow` from a `tool.check` hook can't replace, see [Extend permissions with hooks](/docs/en/permissions#precedence-among-rules-hooks-and-mods).

### Handle a hook that fails

A hook that fails doesn't break the session, and a `.catch` handler lets you decide what happens instead. When a hook with no `.catch` handler throws, times out, or returns a result of the wrong shape, the outcome depends on whether it had called `next`:

* **It failed before calling `next`**: Claude Code skips it, and the next handler runs in its place
* **It failed after `next` resolved**: that result stands, and nothing runs a second time

Claude Code reports the failure in one line that names the mod, the event, and the reason, such as `my-mod: tool.call hook skipped: threw Error: boom`. Where that line appears depends on the session, as listed in [Find out why a mod does nothing](/docs/en/plugins/mods/troubleshoot#find-out-why-a-mod-does-nothing). A `ui.render` hook whose [tree doesn't validate](/docs/en/plugins/mods/interface#build-a-tree-from-elements) counts as one that returned the wrong shape.
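
A minimal sketch of the two failure cases, covering thrown errors only and not timeouts or wrong shapes, could look like this. The names `runHook`, `downstream`, and `demo` are hypothetical, and `console.log` stands in for wherever the line is reported:

```javascript theme={null}
// Hypothetical model of a hook with no .catch handler. Handles thrown errors only
async function runHook(mod, eventName, hook, e, downstream) {
  let pending
  // Remember the promise, so a later failure can reuse the result
  const next = (event) => (pending = downstream(event))
  try {
    return await hook({}, e, next)
  } catch (error) {
    console.log(`${mod}: ${eventName} hook skipped: threw ${error}`)
    // Reuse the earlier result if there is one, otherwise run the next handler now
    return pending ?? downstream(e)
  }
}

// Counts how many times the next handler runs for a given hook
async function demo(hook) {
  let runs = 0
  const downstream = async () => {
    runs += 1
    return 'output'
  }
  const result = await runHook('my-mod', 'tool.call', hook, { tool: 'Bash' }, downstream)
  return { result, runs }
}

const failsBefore = async () => {
  throw new Error('boom')
}
const failsAfter = async ($, e, next) => {
  await next(e)
  throw new Error('boom')
}

demo(failsBefore).then(console.log)
demo(failsAfter).then(console.log)
```

In both runs the next handler executes exactly once, which means a guard with no `.catch` handler lets the call through when it fails.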

To make a hook that blocks calls fail closed, add a `.catch` error handler that answers in its place. Here, `guard` is your hook function, and the handler tests [`next.called`](/docs/en/plugins/mods/reference#the-hook-function) to tell whether `guard` had already called `next` when it failed:

```javascript theme={null}
// on returns a registration, and .catch attaches a handler to that one hook
on('tool.call', { tool: ['Bash', 'Monitor'] }, guard).catch(async ($, e, next) => {
  // guard had already called next, so return what came back
  if (next.called) return next(e)
  // next.error.kind says how guard failed, such as 'throw' or 'timeout'
  return { deny: 'The command guard failed, so this command was not run: ' + next.error.kind }
})
```

When `guard` throws or times out on a [Bash or Monitor](#guard-or-change-a-tool-call) call, Claude Code calls the handler with the same event:

* **`guard` failed before it called `next`**: the command doesn't run, and Claude reads the `deny` text, which ends with the value of `next.error.kind`
* **`guard` failed after it called `next`**: the handler's `next(e)` doesn't run the command again. It resolves to the result of `guard`'s call, and Claude reads that result

The handler has its own, shorter [time limit](/docs/en/plugins/mods/reference#limits). If the handler itself throws or times out, Claude Code skips the hook as if it had no handler. In that case, if `guard` hadn't called `next`, the command proceeds as it would without the mod.
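
To try the handler's branches outside a session, you could model them as follows. This sketch simulates thrown errors only, and `runWithCatch`, `failClosed`, `downstream`, and `demo` are hypothetical names rather than part of the mods API:

```javascript theme={null}
// Hypothetical model of a hook with a .catch handler. Simulates thrown errors only
async function runWithCatch(guard, handler, e, downstream) {
  let pending
  const next = (event) => (pending = downstream(event))
  try {
    return await guard({}, e, next)
  } catch {
    // The handler's next reuses an earlier result instead of running the command again
    const replay = (event) => (pending ??= downstream(event))
    replay.called = pending !== undefined
    replay.error = { kind: 'throw' }
    try {
      return await handler({}, e, replay)
    } catch {
      // The handler failed too, so act as if the hook had no handler
      return pending ?? downstream(e)
    }
  }
}

// The fail-closed handler for a tool.call guard
async function failClosed($, e, next) {
  if (next.called) return next(e)
  return { deny: 'The command guard failed, so this command was not run: ' + next.error.kind }
}

// Counts how many times the command runs for a given guard
async function demo(guard) {
  let runs = 0
  const runCommand = async () => {
    runs += 1
    return 'output'
  }
  const result = await runWithCatch(guard, failClosed, { tool: 'Bash', command: 'ls' }, runCommand)
  return { result, runs }
}

const failsEarly = async () => {
  throw new Error('boom')
}
const failsLate = async ($, e, next) => {
  await next(e)
  throw new Error('boom')
}

demo(failsEarly).then(console.log)
demo(failsLate).then(console.log)
```

With `failsEarly` the command never runs and the result is the `deny`. With `failsLate` the command runs once and its output is returned.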

The same handler shape fits a guard on `prompt.submit` or `config.set`. When `next.called` is false, return the refusal for that event: `{ drop: 'the reason' }` for `prompt.submit`, `{ deny: 'the reason' }` for `config.set`.
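
Because only the refusal differs, one option is to build both handlers from a shared helper. In this sketch, `failClosed`, `addGuards`, `promptGuard`, `configGuard`, and the reason text are hypothetical:

```javascript theme={null}
// Hypothetical helper: refusal turns a reason into the shape the event expects
function failClosed(refusal) {
  return async ($, e, next) => {
    // The guard had already called next, so return what came back
    if (next.called) return next(e)
    return refusal('The guard failed: ' + next.error.kind)
  }
}

// Hypothetical setup function. promptGuard and configGuard are your hook functions
function addGuards(on, promptGuard, configGuard) {
  on('prompt.submit', promptGuard).catch(failClosed((reason) => ({ drop: reason })))
  on('config.set', configGuard).catch(failClosed((reason) => ({ deny: reason })))
}
```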

At `tool.check` and `plugin.register`, a refusal returned after `next` resolved still holds, so return it without testing `next.called`:

* **`tool.check`**: return `{ decision: 'deny', reason: 'the reason' }`
* **`plugin.register`**: return `{ refuse: 'the reason' }`. On v2.1.326 or later, the other mod's whole plugin then stays out. To stop only the mod, see [Refuse mods when your check fails](/docs/en/plugins/mods/admin#refuse-mods-when-your-check-fails).
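
A sketch of both handlers. The names `addStrictGuards`, `checkGuard`, and `pluginGuard` and the reason text are hypothetical:

```javascript theme={null}
// Hypothetical setup function. checkGuard and pluginGuard are your hook functions.
function addStrictGuards(on, checkGuard, pluginGuard) {
  // No next.called test: the refusal holds even if the guard had called next
  on('tool.check', checkGuard).catch(async ($, e, next) => ({
    decision: 'deny',
    reason: 'The tool check failed',
  }))
  on('plugin.register', pluginGuard).catch(async ($, e, next) => ({
    refuse: 'The mod check failed',
  }))
}
```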

At `tool.call`, a `deny` returned after `next` resolved [withholds the result from Claude](#guard-or-change-a-tool-call).

## Next steps

* [Use the mods API](/docs/en/plugins/mods/api): add commands and tools, call a model, and run work on a timer
* [Draw in the interface](/docs/en/plugins/mods/interface): show what your hooks collect in a pane or above the prompt
* [Test a mod](/docs/en/plugins/mods/test): fire any of these events from a test
* [Mods reference](/docs/en/plugins/mods/reference): where to look up an event, and the limits