# Interface gallery for mods
Source: https://code.claude.com/docs/en/plugins/mods/gallery

See the interface elements a Claude Code mod can draw, such as text, buttons, fields, Markdown, code, and diffs, with sample code and terminal screenshots.

A mod draws its interface from elements: text, boxes, buttons, fields, and a few that format content for you. The samples here show the code that draws an element, and most come with a screenshot of the result in a terminal pane, so you can pick an element by how it looks.

To learn how drawing works, start with [Draw in the interface](/docs/en/plugins/mods/interface). For which apps draw each element, see [Build a tree from elements](/docs/en/plugins/mods/interface#build-a-tree-from-elements). The [type declarations](/docs/en/plugins/mods/reference#look-up) list every prop.

## Try a sample

The samples on this page are snippets, not whole mods. Each one is the code for one element and anything nested inside it.

To see a sample in your own terminal, create the small mod in these steps and paste the sample into it. The mod adds a `/gallery` command that opens a pane and draws the sample there. A [pane](/docs/en/plugins/mods/interface#pick-where-to-draw) is a sidebar beside the transcript in a wide fullscreen terminal, or a framed region above the prompt otherwise.

**1. Create the mod**

Create a directory named `gallery` with `.claude-plugin` and `hooks` directories inside it. [Create a mod](/docs/en/plugins/mods/create#write-a-mod-yourself) explains the files.

Save the manifest as `gallery/.claude-plugin/plugin.json`:

```json gallery/.claude-plugin/plugin.json theme={null}
{
  "name": "gallery",
  "version": "0.1.0",
  "description": "Opens a pane that draws one sample",
  "author": { "name": "Your Name" }
}
```

Name your entry point in `gallery/hooks/hooks.json`:

```json gallery/hooks/hooks.json theme={null}
{
  "modules": ["./register.js"]
}
```

Save the code as `gallery/hooks/register.js`. It adds a `/gallery` command that opens a pane, and draws `Plain text` in that pane:

```javascript gallery/hooks/register.js theme={null}
// Stands in for your own callback in the samples that take one
const noop = () => {}
// The Select sample keeps its choice here
let picked = 'md'

// The Raster sample packs its cells with this function
const DEFAULT_COLOR = 0x01000000
function cellsOf(rows) {
  const numbers = rows.flat().flatMap(([char, color]) => [char.codePointAt(0), color, DEFAULT_COLOR])
  return new Uint8Array(Uint32Array.from(numbers).buffer).toBase64()
}

export function register(on) {
  on('session.start', async ($, e, next) => {
    await $.command.register({ name: 'gallery', description: 'Open the sample pane' })
    return next(e)
  })

  on('command.run', { command: 'gallery' }, async ($) => {
    await $.ui.open({ id: 'gallery', focus: true, closeOnEscape: true })
    return {}
  })

  on('ui.render', { component: 'Pane' }, async ($, e, next) => {
    if (e.requestId !== 'gallery') return next(e)
    const { Box, Text, Button, Input, Select, Link, Markdown, Code, Raster, Svg } = $.ui.resolve(e)
    // Replace the element after return with a sample
    return Text({ children: ['Plain text'] })
  })
}
```

**2. Run the mod**

In your shell, start Claude Code from the directory that holds `gallery`:

```bash theme={null}
claude --plugin-dir ./gallery
```

At the Claude Code prompt, run `/gallery`. A pane opens with `Plain text` in it.

**3. Swap in a sample**

Copy a sample from this page. In `register.js`, paste it over `Text({ children: ['Plain text'] })`, so that it follows the `return` keyword, and save the file. Run `/gallery` again to see the new sample.

## Pick an element

The samples are grouped by what you want to put on screen:

* **[Show text](#show-text)**: `Text`, `Markdown`, and `Link`
* **[Show code and changes](#show-code-and-changes)**: `Code`
* **[Arrange elements](#arrange-elements)**: `Box`
* **[Take input](#take-input)**: `Button`, `Input`, and `Select`
* **[Draw pictures](#draw-pictures)**: `Raster`, `Svg`, `Image`, and `Client`

## Show text

Three elements put words on screen: `Text` for your own styling, `Markdown` for content that's already formatted, and `Link` for a URL.

### `Text`

`Text` draws a string with the styles you give it. This sample shows plain text and eight styles, one on each line:

```javascript theme={null}
Box({
  flexDirection: 'column',
  children: [
    Text({ children: ['Plain text'] }),
    Text({ bold: true, children: ['bold'] }),
    Text({ italic: true, children: ['italic'] }),
    Text({ underline: true, children: ['underline'] }),
    Text({ strikethrough: true, children: ['strikethrough'] }),
    Text({ dimColor: true, children: ['dimColor'] }),
    Text({ inverse: true, children: ['inverse'] }),
    Text({ color: 'red', children: ["color: 'red'"] }),
    Text({ backgroundColor: 'blue', children: ["backgroundColor: 'blue'"] }),
  ],
})
```

![A pane with nine lines of text, each named for its style: plain, bold, italic, underline, strikethrough, dimColor in gray, inverse, color red, and backgroundColor blue.](https://mintcdn.com/claude-code/EXkwf0kKMewZsyod/images/mods-el-text-light.png?fit=max\&auto=format\&n=EXkwf0kKMewZsyod\&q=85\&s=90724ce3953d9347b61b6a9266fda451)

`dimColor` draws the text in gray. `backgroundColor` fills only the width of the text.
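
Styles are ordinary props, so you can choose them from data. This is a minimal sketch of that idea. The names `STATUS_STYLES` and `statusText` are hypothetical, and it assumes one `Text` can take several styles at once:

```javascript
// Hypothetical table: the Text props that style each status
const STATUS_STYLES = {
  failed: { color: 'red', bold: true }, // Assumes styles combine on one Text
  skipped: { dimColor: true },
}

// Hypothetical helper: a status missing from the table gets no style props
function statusText(Text, status, label) {
  return Text({ ...STATUS_STYLES[status], children: [label] })
}
```

To try it, paste it above `register` and return `statusText(Text, 'failed', 'Build failed')`.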

### `Markdown`

`Markdown` formats text the way Claude's replies are formatted. Pass the content in `text`, not in `children`:

```javascript theme={null}
Markdown({
  text: '## Release notes\n\nThis build has **two** fixes and one `flag`:\n\n- Faster start\n- Fewer prompts\n\n> Quoted text',
})
```

![A pane with a bold heading, Release notes, then a sentence with one bold word and one colored code word, a two-item list, and a quote drawn in italics with a bar on its left.](https://mintcdn.com/claude-code/EXkwf0kKMewZsyod/images/mods-el-markdown-light.png?fit=max\&auto=format\&n=EXkwf0kKMewZsyod\&q=85\&s=e40eacc4e3fbe06eb003f4463f552ec1)

A heading draws in bold without its `#` marks. Inline code draws in color without its backticks. A quote draws in italics with a bar on its left.
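
Because `text` is one string, content that comes from data has to be joined first. One way might be a small helper such as `releaseNotes`, a hypothetical name used only for this sketch:

```javascript
// Hypothetical helper: builds a heading and a bullet list as one Markdown string
function releaseNotes(title, items) {
  const list = items.map((item) => `- ${item}`).join('\n')
  // A blank line separates the heading from the list
  return `## ${title}\n\n${list}`
}
```

With the helper above `register`, return `Markdown({ text: releaseNotes('Release notes', ['Faster start', 'Fewer prompts']) })`.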

### `Link`

`Link` draws a label followed by its URL:

```javascript theme={null}
Link({ href: 'https://code.claude.com/docs', label: 'Claude Code docs' })
```

![A pane with one line: the label Claude Code docs, then the URL in gray.](https://mintcdn.com/claude-code/EXkwf0kKMewZsyod/images/mods-el-link-light.png?fit=max\&auto=format\&n=EXkwf0kKMewZsyod\&q=85\&s=8217bd2dfb561a8ba57023c6d89ea977)

The terminal draws the URL as text after the label. Whether a click opens it depends on the user's terminal.

## Show code and changes

`Code` draws either source text in Claude Code's own syntax colors or a diff. In the VS Code extension, `Code` shows its `source` as plain text, with none of the colors, line numbers, or diff shading in these screenshots.

### `Code`

Name the `language`, or pass a `path` for Claude Code to infer it from. Set `startLine` to number the lines, starting at that value:

```javascript theme={null}
Code({
  language: 'javascript',
  startLine: 1,
  source: "const name = 'mods'\nconsole.log('hello ' + name)",
})
```

![A pane with two numbered lines of JavaScript in syntax colors.](https://mintcdn.com/claude-code/EXkwf0kKMewZsyod/images/mods-el-code-light.png?fit=max\&auto=format\&n=EXkwf0kKMewZsyod\&q=85\&s=4e13f5d506d3fdcc59d6d9524f48d2a9)

The colors come from the user's theme.
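
`path` and `startLine` together suit an excerpt that keeps the line numbers of its file. This sketch builds those props with a hypothetical helper, `excerptProps`, and assumes you already have the file's text with `\n` line endings:

```javascript
// Hypothetical helper: Code props for lines first through last, counted from 1
function excerptProps(path, text, first, last) {
  // slice counts from 0 and excludes its end, so first - 1 and last cover both ends
  const lines = text.split('\n').slice(first - 1, last)
  return { path, startLine: first, source: lines.join('\n') }
}
```

For example, `Code(excerptProps('app.js', text, 40, 52))` passes lines 40 through 52 of a hypothetical `app.js`, numbered from 40.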

### `Code` as a diff

With `format: 'diff'`, `source` is one or more unified diff hunks:

```javascript theme={null}
Code({
  format: 'diff',
  source: '@@ -1,3 +1,3 @@\n # Mods\n-A mod is a plugin.\n+A mod is a plugin that runs code.\n Read on.',
})
```

![A pane with a four-line diff. The removed line is shaded red and the added line green, each with its line number. In the added line, the words that runs code have a stronger shade.](https://mintcdn.com/claude-code/EXkwf0kKMewZsyod/images/mods-el-diff-light.png?fit=max\&auto=format\&n=EXkwf0kKMewZsyod\&q=85\&s=4f12c9f7229ceccd9b4f47479a7235dd)

Claude Code draws line numbers in place of the `@@` line. Where a removed line and an added line are alike, the words that changed get a stronger shade.
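
In a unified diff, the `@@` line gives the start and line count for the old text, then for the new text. This sketch computes those counts with a hypothetical helper, `hunkOf`. It assumes the hunk has at least one context line and starts on the same line in both versions:

```javascript
// Hypothetical helper: each line starts with ' ' (context), '-' (removed), or '+' (added)
// Assumes at least one context line and the same start line in both versions
function hunkOf(start, lines) {
  const oldCount = lines.filter((line) => !line.startsWith('+')).length // Context and removed
  const newCount = lines.filter((line) => !line.startsWith('-')).length // Context and added
  return [`@@ -${start},${oldCount} +${start},${newCount} @@`, ...lines].join('\n')
}
```

Given the four lines of the diff sample and a start of `1`, it writes the same `@@ -1,3 +1,3 @@` header.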

## Arrange elements

### `Box`

`Box` lays out what's inside it in a row or a column, and can draw a border. This sample puts a row of words above a bordered box:

```javascript theme={null}
Box({
  flexDirection: 'column',
  gap: 1,
  children: [
    Box({
      flexDirection: 'row',
      columnGap: 4,
      children: [Text({ children: ['a row'] }), Text({ children: ['of three'] }), Text({ children: ['items'] })],
    }),
    Box({
      borderStyle: 'round',
      paddingX: 1,
      children: [Text({ children: ["borderStyle: 'round'"] })],
    }),
  ],
})
```

![A pane with three words in a row, four columns apart, then a blank row, then a rounded border around one line of text. The border runs the full width of the pane.](https://mintcdn.com/claude-code/EXkwf0kKMewZsyod/images/mods-el-box-light.png?fit=max\&auto=format\&n=EXkwf0kKMewZsyod\&q=85\&s=cb9263bb02f5c8afb6e5b8450e0cdadc)

The border stretches to the width of the pane.
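
Rows nested in a bordered column make a simple card of names and values. This is a sketch with a hypothetical `card` helper. It uses only props from the samples on this page:

```javascript
// Hypothetical helper: fields is a list of [name, value] string pairs
function card({ Box, Text }, fields) {
  const rows = fields.map(([name, value]) =>
    Box({
      flexDirection: 'row',
      columnGap: 2,
      children: [
        Text({ dimColor: true, children: [name] }),
        Text({ children: [value] }),
      ],
    }),
  )
  return Box({ flexDirection: 'column', borderStyle: 'round', paddingX: 1, children: rows })
}
```

With the helper above `register`, return `card({ Box, Text }, [['Name', 'gallery'], ['Version', '0.1.0']])`.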

## Take input

`Button`, `Input`, and `Select` are controls: the user moves between them with Tab and uses the one that has the focus. [Keyboard focus and hotkeys](/docs/en/plugins/mods/interface#know-which-keys-your-mod-can-receive) covers which keys reach them.

Open a pane with `focus: true` to request keyboard focus for it. Typed letters reach an `Input` once it has the focus. To choose which field has the focus when the pane opens, see [Set a hotkey and the first focus](/docs/en/plugins/mods/interface#set-a-hotkey-and-the-first-focus).

### `Button`

A button runs `onPress`. This sample shows the default form, a `plain` button with a hotkey, and a dim one:

```javascript theme={null}
Box({
  flexDirection: 'column',
  children: [
    Button({ key: 'save', label: 'Save', onPress: noop }),
    Button({ key: 'next', label: 'Next', hotkey: 'n', plain: true, onPress: noop }),
    Button({ key: 'skip', label: 'Skip', dimColor: true, onPress: noop }),
  ],
})
```

![A pane with three buttons, one per line: Save in brackets, n: Next without brackets and with the n in color, and Skip in brackets in gray.](https://mintcdn.com/claude-code/EXkwf0kKMewZsyod/images/mods-el-button-light.png?fit=max\&auto=format\&n=EXkwf0kKMewZsyod\&q=85\&s=8c638c15e12d9736f327dfcaa797b512)

A button that has the focus draws in inverse video. Here the user has pressed Tab twice:

![The same three buttons, with the second one, n: Next, drawn in inverse video.](https://mintcdn.com/claude-code/EXkwf0kKMewZsyod/images/mods-el-button-plain-focused-light.png?fit=max\&auto=format\&n=EXkwf0kKMewZsyod\&q=85\&s=a6224e58d10752a894615047d9824ad9)
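
To replace `noop` with real work, give each button its own callback. This sketch builds a row of buttons from a list and records the last one pressed. `actionRow` and `lastAction` are hypothetical names, and it assumes each key starts with a different letter:

```javascript
// Hypothetical state: the key of the last button pressed
let lastAction = null

// Hypothetical helper: one plain button per { key, label } action
function actionRow({ Box, Button }, actions) {
  const buttons = actions.map(({ key, label }) =>
    Button({
      key,
      label,
      hotkey: key[0], // Assumes no two keys share a first letter
      plain: true,
      onPress: () => {
        lastAction = key
      },
    }),
  )
  return Box({ flexDirection: 'row', columnGap: 2, children: buttons })
}
```

With the code above `register`, return `actionRow({ Box, Button }, [{ key: 'save', label: 'Save' }, { key: 'next', label: 'Next' }])`.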

### `Input`

An `Input` is a text field that holds one line by default and runs `onSubmit` when the user presses Enter:

```javascript theme={null}
Input({
  key: 'title',
  label: 'Title',
  placeholder: 'Type a title and press Enter',
  value: '',
  submitLabel: 'save',
  onSubmit: noop,
})
```

Without the focus, the field shows its label and its placeholder:

![A pane with one line: the label Title, then the placeholder Type a title and press Enter in gray.](https://mintcdn.com/claude-code/EXkwf0kKMewZsyod/images/mods-el-input-light.png?fit=max\&auto=format\&n=EXkwf0kKMewZsyod\&q=85\&s=7d580be1aaf5507032e1962b9167d725)

With the focus, the label turns bold, a cursor appears, and the `submitLabel` shows after `⏎`:

![The same field with its label in bold, a block cursor on the first letter of the placeholder, and a return sign followed by the word save.](https://mintcdn.com/claude-code/EXkwf0kKMewZsyod/images/mods-el-input-focused-light.png?fit=max\&auto=format\&n=EXkwf0kKMewZsyod\&q=85\&s=dcfcce0174480cc624d06c8521734fe7)

Typing replaces the placeholder:

![The same field holding the typed letters Rel, followed by the return sign and the word save.](https://mintcdn.com/claude-code/EXkwf0kKMewZsyod/images/mods-el-input-typed-light.png?fit=max\&auto=format\&n=EXkwf0kKMewZsyod\&q=85\&s=4eb6d4443763a21415dad4e426bc747a)

Set `rows` to 2 or more for a field that holds several lines, such as a note or a commit message:

```javascript theme={null}
Input({
  key: 'note',
  label: 'Note',
  placeholder: 'Write a note',
  rows: 4,
  onSubmit: noop,
})
```

The terminal and the Desktop app draw the rows. `rows` requires Claude Code v2.1.301 or later. On earlier versions, and in the VS Code extension, the field holds one line.

The field takes up the number of rows you set, up to the height of the pane or band it's drawn in. While the field has the focus, longer text scrolls inside it.

* In the terminal, Enter still submits. The user starts a new line with the same keys as in the prompt: a backslash followed by Enter, or Shift+Enter where [the terminal emulator supports it](/docs/en/terminal-config#enter-multiline-prompts).
* In the terminal, Up and Down move between the field's rows. From the first row, Up moves to the previous control, and from the last row, Down moves to the next one.
* `onSubmit` and `onInput` receive the whole text with its lines joined by `\n`.
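
Since the lines arrive joined by `\n`, a callback can split them again. This sketch separates a commit message into its first line and the rest, with a hypothetical helper named `splitMessage`:

```javascript
// Hypothetical helper: the first line is the subject and the remaining lines are the body
function splitMessage(text) {
  const [subject, ...rest] = text.split('\n')
  // trim drops the blank line that usually separates the two
  return { subject: subject.trim(), body: rest.join('\n').trim() }
}
```

Assuming the text is the callback's first argument, call `splitMessage(text)` inside `onSubmit: (text) => { ... }`.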

### `Select`

A `Select` lets the user pick one of several options, and runs `onSelect` with the option's `value`:

```javascript theme={null}
Select({
  key: 'format',
  label: 'Format',
  value: picked,
  options: [
    { value: 'md', label: 'Markdown' },
    { value: 'html', label: 'HTML' },
    { value: 'txt', label: 'Plain text' },
  ],
  onSelect: (value) => {
    picked = value
  },
})
```

Closed, it shows its label and the current option:

![A pane with one line: the label Format, the current option Markdown, and a small down arrow.](https://mintcdn.com/claude-code/EXkwf0kKMewZsyod/images/mods-el-select-light.png?fit=max\&auto=format\&n=EXkwf0kKMewZsyod\&q=85\&s=4e3b18268ffd87d2cad06442e6d661a9)

Open, it lists its options and highlights one:

![The picker open, with its three options listed under the label. The second option, HTML, is drawn in inverse video.](https://mintcdn.com/claude-code/EXkwf0kKMewZsyod/images/mods-el-select-moved-light.png?fit=max\&auto=format\&n=EXkwf0kKMewZsyod\&q=85\&s=deb6ce0a49d213235feedaa79ac658c0)

After the user picks an option, the list closes:

![The picker closed again, now showing HTML as the current option.](https://mintcdn.com/claude-code/EXkwf0kKMewZsyod/images/mods-el-select-picked-light.png?fit=max\&auto=format\&n=EXkwf0kKMewZsyod\&q=85\&s=f065ab5bc479868f03088dc736f17097)
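
Because `onSelect` passes the option's `value`, one table keyed by that value can hold both the labels and what each choice does. This is a sketch of that pattern, and `FORMATS`, `formatOptions`, and `headingIn` are hypothetical names:

```javascript
// Hypothetical table: each key is an option's value
const FORMATS = {
  md: { label: 'Markdown', heading: (text) => `# ${text}` },
  html: { label: 'HTML', heading: (text) => `<h1>${text}</h1>` }, // Doesn't escape text
  txt: { label: 'Plain text', heading: (text) => text },
}

// The { value, label } list a Select takes, in the table's order
const formatOptions = Object.entries(FORMATS).map(([value, { label }]) => ({ value, label }))

// Hypothetical helper: formats a heading for the value the user picked
function headingIn(value, text) {
  return FORMATS[value].heading(text)
}
```

Pass `options: formatOptions` to the `Select`, and call `headingIn(picked, 'Notes')` where you need the result.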

## Draw pictures

### `Raster`

A `Raster` is a grid of colored character cells, for a heat map, a sparkline, or a game board. The terminal draws it. This sample uses the `cellsOf` function in the starter module, which packs the cells into the string a `Raster` takes. [Draw a grid of colored cells](/docs/en/plugins/mods/interface#draw-a-grid-of-colored-cells) explains that format:

```javascript theme={null}
Raster({
  key: 'grid',
  columns: 3,
  rows: 2,
  cells: cellsOf([
    [['█', 0x2e7d32], ['█', 0xf9a825], ['█', 0xc62828]],
    [['█', 0x2e7d32], ['█', 0x2e7d32], ['█', 0xf9a825]],
  ]),
})
```

![A pane with a small grid of colored blocks, two rows of three: green, amber, and red, then green, green, and amber.](https://mintcdn.com/claude-code/EXkwf0kKMewZsyod/images/mods-el-raster-light.png?fit=max\&auto=format\&n=EXkwf0kKMewZsyod\&q=85\&s=5ed719481d3dd45b568bab696e57bf16)
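
A sparkline is a grid with one row, where each value picks a block character by height. This sketch builds the `[char, color]` pairs that `cellsOf` takes. `BLOCKS` and `sparklineRow` are hypothetical names, and it assumes no value is negative:

```javascript
// Eight block characters, from shortest to tallest
const BLOCKS = [...'▁▂▃▄▅▆▇█']

// Hypothetical helper: one [char, color] cell per value, assuming values are 0 or more
function sparklineRow(values, color) {
  const max = Math.max(...values) || 1 // Avoids dividing by zero when every value is 0
  return values.map((value) => [BLOCKS[Math.round((value / max) * (BLOCKS.length - 1))], color])
}
```

With the code above `register`, return `Raster({ key: 'spark', columns: 3, rows: 1, cells: cellsOf([sparklineRow([0, 3, 7], 0x2e7d32)]) })`.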

A `Raster` rounds each color to a smaller palette, so `0x2e7d32` draws as `#337733`.

### `Svg`

An `Svg` draws an SVG document in the Desktop app and the VS Code extension:

```javascript theme={null}
Svg({
  alt: 'Three bars of rising height',
  width: 120,
  height: 60,
  source:
    '<svg xmlns="http://www.w3.org/2000/svg" viewBox="0 0 120 60"><rect x="10" y="40" width="20" height="20" fill="#2e7d32"/><rect x="50" y="25" width="20" height="35" fill="#f9a825"/><rect x="90" y="5" width="20" height="55" fill="#c62828"/></svg>',
})
```
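
`source` is a string, so a chart can be generated from data. This sketch uses a hypothetical helper, `barsSvg`, with the same spacing as the sample. It assumes no bar is taller than the drawing:

```javascript
// Hypothetical helper: bars is a list of [size, fill] pairs, each size at most height
function barsSvg(bars, height = 60) {
  const width = bars.length * 40 // A 40-unit slot per bar
  const rects = bars.map(
    // SVG measures y from the top, so height - size stands each bar on the bottom edge
    ([size, fill], i) => `<rect x="${i * 40 + 10}" y="${height - size}" width="20" height="${size}" fill="${fill}"/>`,
  )
  return `<svg xmlns="http://www.w3.org/2000/svg" viewBox="0 0 ${width} ${height}">${rects.join('')}</svg>`
}
```

`barsSvg([[20, '#2e7d32'], [35, '#f9a825'], [55, '#c62828']])` returns the same `source` as the sample.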

In the terminal, a pane that returns only an `Svg` opens empty. To draw something else there, check [`e.surface`](/docs/en/plugins/mods/interface#pick-where-to-draw) and return a different tree.
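
That check might look like this sketch, which falls back to the `alt` text. The `chart` helper is hypothetical, and `'terminal'` is the value of `e.surface` in the terminal:

```javascript
// The value e.surface has in the terminal
const TERMINAL_SURFACE = 'terminal'

// Hypothetical helper: dim text in the terminal, the picture everywhere else
function chart({ Svg, Text }, surface, source, alt) {
  if (surface === TERMINAL_SURFACE) return Text({ dimColor: true, children: [alt] })
  return Svg({ alt, width: 120, height: 60, source })
}
```

In the `ui.render` handler, return `chart({ Svg, Text }, e.surface, source, 'Three bars of rising height')`, where `source` is your SVG string.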

### `Image` and `Client`

`Image` draws a PNG or raw pixels in the terminal and the Desktop app. `Client` is a region that a second file of yours draws, for animation and pointer input. The [type declarations](/docs/en/plugins/mods/reference#look-up) list their props.

An `Image` draws as a picture in these terminals:

* kitty 0.28 or later
* Ghostty
* iTerm2 3.5 or later. Drawing in iTerm2 requires Claude Code v2.1.305 or later.

In any other terminal, the user sees the `Image`'s `alt` text, dimmed, in place of the picture. Write `alt` text that stands on its own, because it also shows in these cases, among others:

* **GNU screen**: a session running inside screen, in any terminal.
* **tmux**: a session running inside tmux that misses a [requirement for drawing inside tmux](#draw-an-image-inside-tmux).
* **Background sessions**: every [background session](/docs/en/agent-view), whatever terminal it's attached from.
* **iTerm2 outside fullscreen rendering**: in iTerm2 the picture draws only under [fullscreen rendering](/docs/en/fullscreen), and not while [`CLAUDE_CODE_ALT_SCREEN_FULL_REPAINT`](/docs/en/env-vars) is set to `1`. To see the picture, run `/tui fullscreen` at the Claude Code prompt and leave that variable unset.
* **A file path source in iTerm2, tmux, or the Desktop app**: an `Image` with a path in `source.file` shows the `alt` text. To show the picture there, pass it as base64 in `source.png` or `source.rgba`.
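
Passing the picture as base64 avoids the file path case. This sketch encodes PNG bytes you already have, with a hypothetical helper named `pngImageProps`. It uses `toBase64()`, as the starter module does, and the type declarations list the props an `Image` takes:

```javascript
// Hypothetical helper: bytes is a Uint8Array that holds a PNG file
function pngImageProps(bytes, alt) {
  return { alt, source: { png: bytes.toBase64() } }
}
```

The starter module doesn't take `Image` from `$.ui.resolve(e)`. Add it to that list, then return `Image(pngImageProps(bytes, 'Build time by day'))`.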

If your mod's users see the dimmed text in a terminal that draws kitty graphics protocol images with Unicode placeholders, they can set [`CLAUDE_CODE_FORCE_TERMINAL_IMAGES`](/docs/en/env-vars) to `1`. They shouldn't set it inside GNU screen, inside tmux older than 3.3, in a tmux popup, or with tmux's `allow-passthrough` off. In those cases they see no picture, and a box replaces the `alt` text.

#### Draw an `Image` inside tmux

If an `Image` shows its `alt` text inside tmux, check these requirements along with the [other `alt` text cases](#image-and-client), such as a background session:

* Claude Code v2.1.310 or later
* tmux 3.3 or later
* Claude Code runs in a tmux pane, not a tmux popup
* tmux runs inside kitty 0.28 or later, Ghostty, or iTerm2 3.5 or later
* The tmux options `focus-events` and `allow-passthrough` are `on`. Inside kitty or Ghostty, `allow-passthrough` can also be `all`.
* Inside iTerm2, tmux runs [without `-CC`](/docs/en/fullscreen#use-with-tmux), [fullscreen rendering](/docs/en/fullscreen) is on, and `CLAUDE_CODE_ALT_SCREEN_FULL_REPAINT` is unset.
* Inside iTerm2, the tmux window is no bigger than the iTerm2 window. To check, run `tmux display-message -p '#{window_bigger}'` in that tmux window. If it prints `1`, make the tmux window fit, then restart Claude Code.
* The mod's author passes the picture as `png` or `rgba` bytes, not as a `file` path. If you use a mod you didn't write and the other requirements hold, ask its author to check this one.
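
The tmux version and option rules in this list can be sketched as a check. It covers only those rules, not the whole list. The `tmuxProblems` helper, its parameter names, and the `terminal` values are hypothetical:

```javascript
// Hypothetical helper: lists the tmux version and option requirements that aren't met
function tmuxProblems({ version, focusEvents, allowPassthrough, terminal }) {
  const problems = []
  // Reads the first major.minor pair, so 'tmux 3.3a' gives 3 and 3
  const [major, minor] = version.match(/(\d+)\.(\d+)/).slice(1).map(Number)
  if (major < 3 || (major === 3 && minor < 3)) problems.push('tmux is older than 3.3')
  if (focusEvents !== 'on') problems.push('focus-events is not on')
  // Hypothetical terminal names. Only kitty and Ghostty also accept 'all'
  const accepted = ['kitty', 'ghostty'].includes(terminal) ? ['on', 'all'] : ['on']
  if (!accepted.includes(allowPassthrough)) problems.push(`allow-passthrough is not ${accepted.join(' or ')}`)
  return problems
}
```

The values come from `tmux -V`, `tmux show-options -gv focus-events`, and `tmux show-options -gv allow-passthrough`.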

For each tmux option that isn't already set as required, run its command in your shell:

```bash theme={null}
tmux set -g allow-passthrough on
tmux set -g focus-events on
```

Then detach from tmux, attach again, and restart Claude Code. Restart it again whenever you attach tmux from a different terminal. To keep both options across tmux server restarts, also [add both lines to `~/.tmux.conf`](/docs/en/terminal-config#configure-tmux), without the leading `tmux`.

## See where a mod can draw

The samples all draw in a pane. A mod can also draw in other places, or ask Claude Code to show something for it:

* **Pane and band**: [Pick where to draw](/docs/en/plugins/mods/interface#pick-where-to-draw)
* **Claude Code's own rows, such as the spinner**: [Change what Claude Code already draws](/docs/en/plugins/mods/interface#change-what-claude-code-already-draws)
* **Toast, status line, and log line**: [Show something without starting a turn](/docs/en/plugins/mods/api#show-something-without-starting-a-turn)
* **Question dialog**: [Hold a tool call until the user decides](/docs/en/plugins/mods/events#hold-a-tool-call-until-the-user-decides)

## Next steps

* [Draw in the interface](/docs/en/plugins/mods/interface): build a pane with tabs, step by step
* [Test a drawing](/docs/en/plugins/mods/test#test-a-drawing): press your buttons from a test
* [Elements reference](/docs/en/plugins/mods/reference#elements): border styles and the props the VS Code extension ignores