# Draw in the interface with a mod
Source: https://code.claude.com/docs/en/plugins/mods/interface

Draw panes, a band above the prompt, buttons, and text fields from a Claude Code mod, handle presses and input, and keep state between redraws and sessions.

A mod can draw its own interface in Claude Code and change parts of the interface Claude Code already draws. Each place a mod can draw is called a [render site](/docs/en/plugins/mods/reference#render-sites), such as a pane, the band above the prompt, or the spinner. Claude Code fires the [`ui.render`](#pick-where-to-draw) event each time it's about to draw a render site, and your hook for that event returns what to draw there.

This map shows where a mod can draw in a terminal session:

![Map of a Claude Code terminal session in fullscreen rendering. A mod can add a pane as a sidebar on the right, a toast at the top right of the transcript, a log line in the transcript, a band above the prompt, and a status line under the prompt. A mod can redraw messages, tool call rows, and the spinner. The prompt is Claude Code's own.](https://mintcdn.com/claude-code/gL7ZNMqlDOLl_1GR/images/mods-screen-map.svg?fit=max\&auto=format\&n=gL7ZNMqlDOLl_1GR\&q=85\&s=438ce26d480d03ad19dc153987a97a83)

In a narrower terminal, the pane sits above the prompt instead of beside the transcript.

Build your [first mod](/docs/en/plugins/mods/create) before you start here. Begin with the worked example, which builds a pane with two tabs and a counter, then read the section for each piece you want to change.

> [!NOTE]
>
> To look up one prop or limit, see the [reference](/docs/en/plugins/mods/reference).

## Build a pane with tabs

In this section you build a mod that adds a `/hello-tabs` command, and the command opens a pane. A pane is a sidebar beside the transcript in a wide fullscreen terminal, or a framed region above the prompt otherwise. This pane shows two tabs, and the second tab has a button that adds one to a counter. The count is still there after you restart Claude Code.

The finished mod looks like this. The recording opens the pane, switches to the second tab, presses the button a few times, and returns to the first tab:

<video aria-label="The /hello-tabs command is typed at the Claude Code prompt and a framed pane opens above it, with '1: One' and '2: Two' across the top and the text 'This is the first tab.' The second tab shows an 'Add one' button beside 'Count: 1', and the count rises to 3. The pane then returns to the first tab." />

The tabs are two buttons in a row. The mod keeps track of which one is active and draws that tab's content under the row.

**1. Create the plugin**

A mod is a plugin with a manifest, a `hooks.json` that points to your code, and the code file. [Create a mod](/docs/en/plugins/mods/create#write-a-mod-yourself) explains each one. Create a directory named `hello-tabs` with `.claude-plugin` and `hooks` directories inside it, then save the first two files.

Save the manifest as `hello-tabs/.claude-plugin/plugin.json`:

```json hello-tabs/.claude-plugin/plugin.json theme={null}
{
  "name": "hello-tabs",
  "version": "0.1.0",
  "description": "Opens a pane with two tabs and a counter",
  "author": { "name": "Your Name" }
}
```

Name your entry point in `hello-tabs/hooks/hooks.json`:

```json hello-tabs/hooks/hooks.json theme={null}
{
  "modules": ["./register.js"]
}
```

**2. Write the code**

The code has three hooks. This list says what each one does, in the order they appear:

* Adds the `/hello-tabs` command, and loads the count an earlier session saved
* Opens the pane when you run that command
* Draws the pane's content: the row of tabs and the open tab's body

Two module-level variables, `tab` and `count`, hold the pane's state.

Save this as `hello-tabs/hooks/register.js`:

```javascript hello-tabs/hooks/register.js theme={null}
// The pane's id, used to open the pane and to recognize it when drawing
const PANE = 'hello-tabs'

// What the pane shows: which tab is open, and the counter's value
let tab = 'one'
let count = 0

export function register(on) {
  // Runs before your first prompt, and again after a reload
  on('session.start', async ($, e, next) => {
    await $.command.register({ name: 'hello-tabs', description: 'Open the hello-tabs pane' })
    // Load the count an earlier session saved, if there is one
    const saved = await $.store.get('count')
    if (typeof saved === 'number') count = saved
    return next(e)
  })

  // Runs when you type /hello-tabs
  on('command.run', { command: 'hello-tabs' }, async ($) => {
    // Open the pane, give it the keyboard, and let Esc close it
    await $.ui.open({ id: PANE, title: 'Hello tabs', focus: true, closeOnEscape: true })
    // Print nothing in the transcript
    return {}
  })

  // Runs each time Claude Code draws a pane
  on('ui.render', { component: 'Pane' }, async ($, e, next) => {
    // Leave other mods' panes alone
    if (e.requestId !== PANE) return next(e)
    // Get the elements this app can draw
    const { Box, Text, Button } = $.ui.resolve(e)
    // Ask Claude Code to run this hook again
    const redraw = () => $.ui.invalidate('ui.render')

    // One tab: a button that switches to its tab when pressed
    const tabButton = (name, label, hotkey) =>
      Button({
        key: 'tab-' + name,
        label,
        hotkey,
        plain: true,
        // Dim the tab that isn't open
        dimColor: tab !== name,
        onPress: () => {
          tab = name
          redraw()
        },
      })

    // What goes under the tabs, depending on which one is open
    const body =
      tab === 'one'
        ? [Text({ children: ['This is the first tab.'] })]
        : [
            Box({
              flexDirection: 'row',
              columnGap: 2,
              children: [
                Button({
                  key: 'more',
                  label: 'Add one',
                  hotkey: 'a',
                  onPress: async () => {
                    count += 1
                    redraw()
                    // Save the count so it's there after a restart
                    await $.store.set('count', count)
                  },
                }),
                Text({ children: ['Count: ' + count] }),
              ],
            }),
          ]

    // The whole pane: the row of tabs, a blank line, then the body
    return Box({
      flexDirection: 'column',
      children: [
        Box({
          flexDirection: 'row',
          columnGap: 3,
          children: [tabButton('one', 'One', '1'), tabButton('two', 'Two', '2')],
        }),
        Text({ children: [' '] }),
        ...body,
      ],
    })
  })
}
```

A few details about each hook aren't obvious from the code:

* **[`session.start`](/docs/en/plugins/mods/reference#session)** reads the saved count from [`$.store`](#keep-state), a key-value store that persists between sessions on your machine.
* **[`command.run`](/docs/en/plugins/mods/api#add-a-command)** only tells Claude Code the pane exists. Opening a pane draws nothing by itself: Claude Code then fires `ui.render` to ask what goes in it.
* **`ui.render`** returns the element tree, a `Box` that holds other boxes, text, and buttons, and builds it again from `tab` and `count` each time it runs.

Pressing a button runs its `onPress` callback, which changes a variable and calls `redraw`. Claude Code then runs the `ui.render` hook again, and the hook builds a new tree from the new values. Every interactive drawing uses that render cycle: a callback changes state, and the hook renders again from the new state.

**3. Open the pane**

In your shell, start Claude Code with `claude --plugin-dir ./hello-tabs`. At the Claude Code prompt, run `/hello-tabs`. A pane opens with `1: One` and `2: Two` across the top. Press `2`, then press `a`, the hotkey for **Add one**, a few times. The count rises.

**4. Check that the count was saved**

Press Esc to close the pane, then exit the session. In your shell, start Claude Code again with the same `claude --plugin-dir ./hello-tabs` command, and at the Claude Code prompt run `/hello-tabs`. The pane opens on the first tab, because the mod doesn't save `tab`. Press `2`, and the count is where you left it.

To clear the count, have the mod call `$.store.delete('count')`. [Keep state](#keep-state) covers how long each kind of value lasts.
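
As a minimal sketch, a reset command could clear both the variable and the saved value. The `/reset-count` command and the `registerReset` helper are hypothetical names. Add the `$.command.register` call to the `session.start` hook you already have.

```javascript
// Stands in for the module-level count in register.js
let count = 0

// Add this line to the session.start hook you already have:
// await $.command.register({ name: 'reset-count', description: 'Reset the counter' })

// Hypothetical helper: call registerReset(on) from inside register(on)
function registerReset(on) {
  on('command.run', { command: 'reset-count' }, async ($) => {
    // Reset the value the pane draws, and redraw in case the pane is open
    count = 0
    $.ui.invalidate('ui.render')
    // Remove the saved value so the next session starts from zero too
    await $.store.delete('count')
    return {}
  })
}
```

Deleting the key alone would leave the old number in `count` for the rest of the session, so the hook resets both.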

## Pick where to draw

To choose the render site a `ui.render` hook draws in, pass a filter, called a [matcher](/docs/en/plugins/mods/events#filter-which-events-a-hook-handles), as the second argument to `on`. `{ component: 'Pane' }` runs the hook only for panes. In the hook, `e.component` names the site, `e.surface` says which app is drawing, and `e.props` holds the site's own data. For a pane, `e.requestId` is the `id` you opened it with.
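
To see these fields for yourself, a pane can print them. This is a minimal sketch: the `inspector` id and the `registerInspector` helper are hypothetical, and it assumes another hook opens the pane with `$.ui.open({ id: 'inspector' })`.

```javascript
// Hypothetical helper: call registerInspector(on) from inside register(on)
function registerInspector(on) {
  // The matcher limits this hook to panes
  on('ui.render', { component: 'Pane' }, async ($, e, next) => {
    // 'inspector' is a hypothetical pane id, so pass on every other pane
    if (e.requestId !== 'inspector') return next(e)
    const { Box, Text } = $.ui.resolve(e)
    const lines = [
      'component: ' + e.component,
      'surface: ' + e.surface,
      // List the prop names only, and tolerate an event with no props
      'props: ' + Object.keys(e.props ?? {}).join(', '),
    ]
    return Box({
      flexDirection: 'column',
      children: lines.map((line) => Text({ children: [line] })),
    })
  })
}
```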

The pane, the band above the prompt, and the space beside the prompt are empty until a mod fills them.

Select a tab to see what each site is and how to draw in it:

> [tab] Pane
>
> A pane is a sidebar beside the transcript in a wide fullscreen terminal, or a framed region above the prompt otherwise. With several panes open, each gets a tab that shows its title.
>
> A pane appears when your mod calls `$.ui.open` with an `id` you choose, as in `$.ui.open({ id: 'hello-tabs' })`. [Open a pane at the right time](#open-a-pane-at-the-right-time) covers the other fields and when a pane waits for a wider terminal.
>
> To draw in your pane, filter on `{ component: 'Pane' }` and check that `e.requestId` is your `id`.

> [tab] Band above the prompt
>
> The band is a strip directly above the prompt input. Each mod that draws there gets its own row, and the rows stack from the top in the [order mods run in](/docs/en/plugins/mods/events#the-order-mods-run-in).
>
> To draw your mod's row, filter on `{ component: 'AbovePrompt' }` and return a [tree](#build-a-tree-from-elements). To draw nothing, return `next(e)`.
>
> Before v2.1.323, all mods shared one drawing in the band, and your tree replaced what the mods after yours drew. To support those releases too, put the result of `await next(e)` among the children of a [`Box` that stays valid](/docs/en/plugins/mods/troubleshoot#another-mods-band-shows-and-yours-doesnt). On v2.1.323 or later, that child doesn't draw other mods' rows.

> [tab] Beside the prompt
>
> Draw in [`BesidePrompt`](/docs/en/plugins/mods/reference#render-sites) to keep a short status in view beside the prompt, at the bottom right of the terminal. Keep the status within `e.props.maxColumns` columns.
>
> You need Claude Code v2.1.331 or later. In the terminal, you also need [fullscreen rendering](/docs/en/fullscreen), so run `/tui fullscreen` at the Claude Code prompt.
>
> This example shows `busy` or `idle` with a count of tool calls:
>
> ```javascript theme={null}
> let calls = 0
>
> on('tool.call', async ($, e, next) => {
>   calls += 1
>   // Redraw with the new count
>   $.ui.invalidate('ui.render')
>   return next(e)
> })
>
> on('ui.render', { component: 'BesidePrompt' }, async ($, e, next) => {
>   const { Text } = $.ui.resolve(e)
>   const status = (e.props.isWorking ? 'busy ' : 'idle ') + calls
>   // Pass the event on when the status is too wide
>   if (status.length > e.props.maxColumns) return next(e)
>   return Text({ children: [status] })
> })
> ```
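
For the band above the prompt, a hook that also supports releases before v2.1.323 might look like this minimal sketch. The `note` variable and the `registerBand` helper are hypothetical. The sketch puts the result of `await next(e)` among the children of the `Box`.

```javascript
// Hypothetical state: the text this mod shows in the band
let note = ''

// Hypothetical helper: call registerBand(on) from inside register(on)
function registerBand(on) {
  on('ui.render', { component: 'AbovePrompt' }, async ($, e, next) => {
    // Nothing to show, so draw no row
    if (note === '') return next(e)
    const { Box, Text } = $.ui.resolve(e)
    // Before v2.1.323, this holds what the mods after this one drew
    const theirs = await next(e)
    const children = [Text({ children: [note] }), theirs]
    return Box({ flexDirection: 'column', children })
  })
}
```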

A mod can also [place a row of its own in the transcript](#place-a-row-in-the-transcript).

### Change what Claude Code already draws

To change a part Claude Code draws, filter your `ui.render` hook on a render site from this table:

| Site | What it is |
| :- | :- |
| `UserMessage`, `AssistantMessage` | A message in the transcript |
| `ToolUse`, `ToolResult`, `ToolGroup` | A tool call's row, its result, and a collapsed group of calls |
| `CommandOutput` | The row a command printed |
| `AskUserQuestion` | The dialog Claude opens to ask you a question. A `ui.render` hook can't replace it. |
| `Spinner`, `ToolProgress`, `TurnDuration` | Status lines for a turn: the line that animates while Claude works, a running tool's live progress line, and the line that closes a turn |
| `InfoNotice`, `SessionMode`, `PromptHint` | Status lines under the logo, the mode labels in the footer, and the hint line under the prompt |
| `AgentRow` | A subagent's or teammate's row in the agent panel |

`Pane`, `AbovePrompt`, `AskUserQuestion`, `Spinner`, `UserMessage`, `AssistantMessage`, and the tool call sites work in the terminal, the Desktop app, and the VS Code extension. The [render sites table](/docs/en/plugins/mods/reference#render-sites) lists where each of the other sites works. To change the bubbles and font of messages in the Desktop app without a `ui.render` hook, [style the messages with a theme](#style-messages-in-the-desktop-app).

Select a tab to see a hook change a spinner detail, replace the spinner, or leave it alone. The examples read a `calls` variable that another hook counts, as in the [tutorial mod](/docs/en/plugins/mods/create#write-a-mod-yourself).

> [tab] Change a detail
>
> To keep Claude Code's drawing and change one part of it, pass `next` a copy of the event with changed `props`. This hook changes the text after the spinner's word:
>
> ```javascript theme={null}
> on('ui.render', { component: 'Spinner' }, async ($, e, next) => {
>   // Keep Claude Code's spinner, and change the text after its word
>   return next({ ...e, props: { ...e.props, suffix: ' · tool calls: ' + calls + '…' } })
> })
> ```
>
> The spinner keeps its animation and its word, and your text follows the word:
>
> ```text theme={null}
> Thinking · tool calls: 2…
> ```

> [tab] Replace the drawing
>
> To draw something of your own in the site's place, return a tree and don't call `next`. This hook draws one line of text where the spinner would be:
>
> ```javascript theme={null}
> on('ui.render', { component: 'Spinner' }, async ($, e) => {
>   const { Text } = $.ui.resolve(e)
>   // No call to next, so this line is drawn in the spinner's place
>   return Text({ children: ['Claude has made ' + calls + ' tool calls'] })
> })
> ```
>
> While Claude works, your line shows and Claude Code's spinner doesn't:
>
> ```text theme={null}
> Claude has made 2 tool calls
> ```

> [tab] Leave it alone
>
> To leave the site as Claude Code draws it, return `next(e)`. A hook often does that for some events and not others. This hook leaves the spinner alone until there's a call to count:
>
> ```javascript theme={null}
> on('ui.render', { component: 'Spinner' }, async ($, e, next) => {
>   // Nothing to show yet, so pass the event on unchanged
>   if (calls === 0) return next(e)
>   return next({ ...e, props: { ...e.props, suffix: ' · tool calls: ' + calls + '…' } })
> })
> ```
>
> Before the first tool call, the spinner looks the way it does without the mod:
>
> ```text theme={null}
> Thinking…
> ```

At these sites, `next(e)` returns a reference to Claude Code's drawing, `{ type: 'engine', ref }`, unless a mod that runs after yours returned a tree of its own. To change what's in that drawing, pass `next` a copy of the event with different props, as the **Change a detail** tab does. You can return the reference as it is, or place it in a `Box` beside elements of your own:

```javascript theme={null}
on('ui.render', { component: 'Spinner' }, async ($, e, next) => {
  const { Box, Text } = $.ui.resolve(e)
  const theirs = await next(e)
  return Box({ flexDirection: 'column', children: [theirs, Text({ children: ['under the spinner'] })] })
})
```

While Claude works, the spinner animates as before, and `under the spinner` appears below it.

To add to the question dialog, `AskUserQuestion`, return a tree that holds the reference exactly once, with your elements above it. If the tree breaks either rule, Claude Code draws its own dialog instead.
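
A minimal sketch of that shape puts one line of text above the dialog. The `registerQuestionNote` helper and the note's wording are hypothetical:

```javascript
// Hypothetical helper: call registerQuestionNote(on) from inside register(on)
function registerQuestionNote(on) {
  on('ui.render', { component: 'AskUserQuestion' }, async ($, e, next) => {
    const { Box, Text } = $.ui.resolve(e)
    // The reference to Claude Code's own dialog
    const dialog = await next(e)
    return Box({
      flexDirection: 'column',
      // Your element comes first, and the reference appears once, below it
      children: [Text({ children: ['Claude is waiting for your answer'] }), dialog],
    })
  })
}
```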

### Open a pane at the right time

To open a pane, call `$.ui.open` with an `id` you choose. The `id` is the pane's name: your `ui.render` hook checks for it, and you pass it again to close the pane. If another mod has a pane open with that `id`, the call rejects.

```javascript theme={null}
await $.ui.open({ id: 'hello-tabs', title: 'Hello tabs', focus: true })
```

To close the pane, call `$.ui.close` with the `id` you opened it with:

```javascript theme={null}
await $.ui.close({ id: 'hello-tabs' })
```

Besides `id`, `$.ui.open` takes these optional fields:

| Field | What it does |
| :- | :- |
| `title` | The pane's tab label when more than one pane is open |
| `focus` | Requests [keyboard focus](#know-which-keys-your-mod-can-receive) |
| `closeOnEscape` | Makes Esc close the pane |
| `holdToasts` | In the terminal, holds toasts while this pane is the one showing. See [Hold toasts behind a dialog](#hold-toasts-behind-a-dialog). |
| `rows` | The height to ask for when the pane sits above the prompt. The default is a third of the space. |
| `columns` | The width to ask for when the pane sits beside the transcript, at most 45% of the terminal's width. Once the user has resized a pane beside the transcript, in this session or an earlier one, panes open there at the width they set instead. The same 45% limit applies to that width. |
| `placement` | To ask for the whole terminal and [keyboard focus](#know-which-keys-your-mod-can-receive) in [fullscreen rendering](/docs/en/fullscreen), set it to `'full'`. The `'full'` value requires Claude Code v2.1.334 or later and a call made in response to the user's command, prompt, or button press. |

The [VS Code extension](#draw-in-the-vs-code-extension) ignores `rows` and `columns` and sizes the pane itself.
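
As a minimal sketch, one helper can ask for a size in either position or for the whole terminal. The `openSized` name, its `full` parameter, and the sizes are hypothetical:

```javascript
// Hypothetical helper: open the pane with a size, or ask for the whole terminal
async function openSized($, full) {
  const pane = { id: 'hello-tabs', title: 'Hello tabs' }
  if (full) {
    // Needs v2.1.334 or later and a call made in response to the user
    return $.ui.open({ ...pane, placement: 'full' })
  }
  // rows applies above the prompt, and columns applies beside the transcript
  return $.ui.open({ ...pane, rows: 12, columns: 50 })
}
```

A request for 50 columns fits the 45% limit once the terminal is 112 columns wide, because 45% of 112 is 50.4.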

`focus`, `closeOnEscape`, and `holdToasts` accept only `true`, so omit a field to leave it off. Passing `false` throws an error such as `ui.open: focus is true or left out`. To set one of them conditionally, add the field only when the condition holds. This call asks for keyboard focus only when `items` isn't empty:

```javascript theme={null}
const pane = { id: 'hello-tabs', title: 'Hello tabs' }
await $.ui.open(items.length > 0 ? { ...pane, focus: true } : pane)
```

To let a command open the pane while Claude is working, add `immediate: true` when you [register the command](/docs/en/plugins/mods/api#add-a-command). Without it, a command typed during a turn waits for the turn to end.
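
A minimal sketch of that registration, reusing the `hello-tabs` command:

```javascript
export function register(on) {
  on('session.start', async ($, e, next) => {
    await $.command.register({
      name: 'hello-tabs',
      description: 'Open the hello-tabs pane',
      // Run the command right away, even while Claude is working
      immediate: true,
    })
    return next(e)
  })

  on('command.run', { command: 'hello-tabs' }, async ($) => {
    await $.ui.open({ id: 'hello-tabs', title: 'Hello tabs', closeOnEscape: true })
    // Print nothing in the transcript
    return {}
  })
}
```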

#### Hold toasts behind a dialog

Pass `holdToasts: true` to `$.ui.open` when the pane is a dialog the user answers and leaves, so toasts don't appear while they decide. In the terminal, the hold lasts while that pane is the one showing, and a toast raised in that time waits until the hold ends.

The hold covers other mods' toasts and Claude Code's own short-lived notifications as well as the toasts your mod raises with [`$.ui.toast`](/docs/en/plugins/mods/api#show-something-without-starting-a-turn). Leave the field off a pane that stays open, so the user keeps seeing toasts and notifications.
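
A yes-or-no pane is a typical case. This is a minimal sketch: the `/confirm-demo` command, the button labels and hotkeys, and the `registerConfirm` helper are hypothetical.

```javascript
// Hypothetical name for both the command and the pane
const DIALOG = 'confirm-demo'

// Hypothetical helper: call registerConfirm(on) from inside register(on)
function registerConfirm(on) {
  on('session.start', async ($, e, next) => {
    await $.command.register({ name: DIALOG, description: 'Ask a yes-or-no question' })
    return next(e)
  })

  on('command.run', { command: DIALOG }, async ($) => {
    // Hold toasts while the user decides
    await $.ui.open({ id: DIALOG, focus: true, closeOnEscape: true, holdToasts: true })
    return {}
  })

  on('ui.render', { component: 'Pane' }, async ($, e, next) => {
    if (e.requestId !== DIALOG) return next(e)
    const { Box, Text, Button } = $.ui.resolve(e)
    // Each answer closes the pane, then reports the choice in a toast
    const answer = (label, hotkey) =>
      Button({
        key: label,
        label,
        hotkey,
        onPress: async () => {
          await $.ui.close({ id: DIALOG })
          await $.ui.toast('You chose ' + label)
        },
      })
    return Box({
      flexDirection: 'row',
      columnGap: 2,
      children: [Text({ children: ['Continue?'] }), answer('Yes', 'y'), answer('No', 'n')],
    })
  })
}
```

Closing the pane first ends the hold, so the mod's own toast doesn't have to wait.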

#### When a pane waits for a wider terminal

A pane your mod opens without being asked doesn't appear in a narrow terminal, so it can't take over a small screen. Whether it appears depends on what opened it:

* **Opened by something the user did**, such as a command they ran or a button they pressed: the pane appears at any width.
* **Opened by your mod acting by itself**, such as from a timer or a [`turn.start`](/docs/en/plugins/mods/events#follow-a-turn) hook: the pane appears only in a terminal at least 144 columns wide. After the user has opened that pane once themselves, 110 columns is enough.

When the pane appears, `$.ui.open` resolves to `{ isPlaced: true }`. When the pane is waiting, `isPlaced` is `false` and `reason` is a string that says why. A waiting pane appears when the user opens it or widens the terminal. To say something is available without opening a pane, call `$.ui.toast('Your message')`, which shows a toast notification.
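
One way to handle both results is to try the pane once and raise a toast if it has to wait. This minimal sketch assumes a `turn.start` hook takes the same `($, e, next)` arguments as the other hooks on this page. The `registerAutoPane` helper and the toast's wording are hypothetical.

```javascript
// Hypothetical flag so the mod tries only once while it stays loaded
let tried = false

// Hypothetical helper: call registerAutoPane(on) from inside register(on)
function registerAutoPane(on) {
  // Assumption: turn.start receives ($, e, next) like the other hooks
  on('turn.start', async ($, e, next) => {
    if (!tried) {
      tried = true
      // The user didn't ask for this pane, so it can wait for a wider terminal
      const opened = await $.ui.open({ id: 'hello-tabs', title: 'Hello tabs' })
      if (!opened.isPlaced) await $.ui.toast('Run /hello-tabs to see the pane')
    }
    return next(e)
  })
}
```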

### Draw in the VS Code extension

In the VS Code extension, what a mod draws appears in the chat panel with extension version 2.1.299 or later. A session that [doesn't fetch feature flags](/docs/en/env-vars#features-that-need-feature-flag-fetching), such as one on Amazon Bedrock, needs 2.1.304 or later. In a `ui.render` hook for the panel, `e.surface` is `vscode`. To check what the panel draws, see the [render sites](/docs/en/plugins/mods/reference#render-sites) and [elements](#build-a-tree-from-elements) tables and the [props it ignores](/docs/en/plugins/mods/reference#vs-code-ignored-props).

To make a mod work in the panel as well as the terminal, account for these differences:

* **Panes**: in a panel 800 pixels or wider, panes dock beside the conversation, `e.props.placement` is `'dock'`, and `e.viewport.isFullscreen` is `true`. In a narrower panel, panes draw above the prompt box, `placement` is `'inline'`, and a pane shows 12 rows before it scrolls.
* **Toasts and status lines**: these sit in one stack directly above the prompt box, with one status line per mod. When the panel is narrow, the panes join that stack. The stack is hidden while a permission request or a dialog shows.
* **Labels**: the panel frames what a mod draws or rewrites and labels it with the plugin's name, as in **From the token-chart plugin** or **Edited by the token-chart plugin**.
* **Keyboard**: buttons have no hotkeys, so the user clicks a button or presses Enter on it once it has focus.
* **Keyboard focus**: the panel grants a pane's `focus: true` request only when the panel has focus, Claude is idle with no question waiting, and the prompt box is empty.
* **The question dialog**: at `AskUserQuestion`, the panel keeps its own question card and draws your elements above it. Props you pass to `next` don't change the card.
* **Prompt suggestions**: `$.prompt.suggest` resolves with `isShown: false` and shows nothing, because the panel keeps the prompt box's dim suggestion text for Claude's own suggestions.
* **Text limits**: the panel cuts a status line at 200 characters or two rows, and a toast at 500 characters.
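
A pane can account for the keyboard and pane differences by checking `e.surface` and `e.props.placement`. This minimal sketch adapts the counter from `hello-tabs`. The `registerAdaptivePane` helper, the hint text, and the layout choice are hypothetical.

```javascript
// Stands in for the module-level count in hello-tabs
let count = 0

// Hypothetical helper: call registerAdaptivePane(on) from inside register(on)
function registerAdaptivePane(on) {
  on('ui.render', { component: 'Pane' }, async ($, e, next) => {
    if (e.requestId !== 'hello-tabs') return next(e)
    const { Box, Text, Button } = $.ui.resolve(e)
    const inPanel = e.surface === 'vscode'
    // The panel has no hotkeys, so tell the user to click there
    const hint = inPanel ? 'Click Add one' : 'Press a to add one'
    // An inline pane in the panel scrolls after 12 rows, so use one row there
    const isInline = inPanel && e.props.placement === 'inline'
    return Box({
      flexDirection: isInline ? 'row' : 'column',
      columnGap: 2,
      children: [
        Button({
          key: 'more',
          label: 'Add one',
          hotkey: 'a',
          onPress: () => {
            count += 1
            $.ui.invalidate('ui.render')
          },
        }),
        Text({ children: ['Count: ' + count] }),
        Text({ children: [hint] }),
      ],
    })
  })
}
```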

### Place a row in the transcript

A row is a line your mod adds to the transcript in the terminal, after the latest message. It stays at that spot as the conversation goes on, and Claude doesn't see it. `$.ui.place` requires Claude Code v2.1.314 or later.

**1. Place the row**

Call `$.ui.place` with an `id`. The `id` is a name you make up for the row, such as `build-status`. It can be 1 to 64 letters, digits, `_`, or `-`, and each row your mod has in the transcript needs its own.

**2. Draw the row**

Draw the row at the [`Placed`](/docs/en/plugins/mods/reference#render-sites) render site.

This example adds a `/build-status` command. When the user runs the command, the mod adds a row that shows `Build: passing`. The text is fixed to keep the example short. A real mod would draw its own result:

```javascript theme={null}
export function register(on) {
  on('session.start', async ($, e, next) => {
    await $.command.register({ name: 'build-status', description: 'Show the build status' })
    return next(e)
  })

  on('command.run', { command: 'build-status' }, async ($) => {
    const placed = await $.ui.place({ id: 'build-status' })
    // Where nothing draws the row, reply with text instead
    return placed.isPlaced ? {} : { text: 'Build: passing' }
  })

  on('ui.render', { component: 'Placed' }, async ($, e, next) => {
    // This hook runs for every mod's rows, and another mod can use the same id
    if (e.props.plugin !== $.plugin.name || e.props.id !== 'build-status') return next(e)
    const { Text } = $.ui.resolve(e)
    return Text({ children: ['Build: passing'] })
  })
}
```

To try the example, put this code in a [mod](/docs/en/plugins/mods/create). In a terminal session, run `/build-status` at the Claude Code prompt. `Build: passing` appears as a row at the end of the transcript.

The call doesn't always show a row, and a row can go away later, so handle these cases in your mod:

* **The result**: the call resolves to `{ isPlaced: true, requestId }` when the terminal draws the row. Otherwise `isPlaced` is `false` and `reason` says why, as in `no attached surface draws placed rows yet`. One reason is the [limit on rows](/docs/en/plugins/mods/reference#limits) a mod can have at one time.
* **A second call with the same `id`**: while the first row is still in the transcript, the call adds no row and resolves with that row's `requestId`. To change what the row shows, [redraw the row](#redraw-when-something-changes).
* **When the row goes away**: when the conversation ends, when the user rewinds past the row, or, outside [fullscreen rendering](/docs/en/fullscreen), when the conversation is compacted. `--resume` doesn't bring the row back. To show the row again, call `$.ui.place` again.
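
These cases can share one code path, because calling `$.ui.place` either adds the row or finds the one already there. This minimal sketch assumes a repeat call also resolves with `isPlaced: true`. The `status` variable and the `showStatus` and `registerStatusRow` helpers are hypothetical.

```javascript
const ROW = 'build-status'
// Hypothetical state: the text the row shows
let status = 'unknown'

// Hypothetical helper: call it from any hook that learns a new build result
async function showStatus($, value) {
  status = value
  // Adds the row if it's missing, and adds nothing if it's still there
  const placed = await $.ui.place({ id: ROW })
  // Assumption: a repeat call also resolves with isPlaced set to true
  if (placed.isPlaced) $.ui.invalidate('ui.render')
  else await $.ui.toast('Build: ' + status)
  return placed
}

// Hypothetical helper: call registerStatusRow(on) from inside register(on)
function registerStatusRow(on) {
  on('ui.render', { component: 'Placed' }, async ($, e, next) => {
    // Pass on other mods' rows and this mod's other rows
    if (e.props.plugin !== $.plugin.name || e.props.id !== ROW) return next(e)
    const { Text } = $.ui.resolve(e)
    return Text({ children: ['Build: ' + status] })
  })
}
```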

### Put a backdrop behind the conversation

> [!NOTE]
>
> `$.theme.set` and `$.theme.clear` replace `$.ui.backdrop`, which Claude Code v2.1.319 removed. Change `$.ui.backdrop({ id: 'your-backdrop' })` to a `$.theme.set` call like the one in this section's example, and `$.ui.backdrop(undefined)` to `$.theme.clear()`, which removes any mod's backdrop.

To put a backdrop behind the conversation in the Desktop app's Code tab, call [`$.theme.set`](/docs/en/plugins/mods/reference#mods-api-methods) with a `backdrop`, then draw the backdrop at the [`Backdrop`](/docs/en/plugins/mods/reference#render-sites) render site. To take the backdrop off, call `$.theme.clear()`. The terminal doesn't draw backdrops. `$.theme.set` and `$.theme.clear` require Claude Code v2.1.319 or later.

This example requires Claude Code v2.1.323 or later, so [check your version](/docs/en/plugins/mods/overview#turn-mods-on-or-off) first. The mod sets a backdrop when the session starts, draws the backdrop, and adds a `/plain` command that takes the backdrop off:

```javascript theme={null}
export function register(on) {
  // Neither a reload of this mod nor --resume keeps the backdrop, so set it here
  on('session.start', async ($, e, next) => {
    await $.theme.set({ backdrop: { scene: 'night-sky' }, overrideColorScheme: 'dark' })
    await $.command.register({ name: 'plain', description: 'Take the backdrop off' })
    return next(e)
  })

  on('ui.render', { component: 'Backdrop' }, async ($, e, next) => {
    // This hook runs for every mod's backdrop, and another mod can use the same scene
    if (e.props.plugin !== $.plugin.name || e.props.scene !== 'night-sky') return next(e)
    const { Box, Text } = $.ui.resolve(e)
    return Box({ backgroundColor: 'blue', children: [Text({ children: ['Night sky'] })] })
  })

  on('command.run', { command: 'plain' }, async ($) => {
    const cleared = await $.theme.clear()
    return { text: cleared.reason }
  })
}
```

> [!NOTE]
>
> Before v2.1.323, write `id` in place of `scene` in the `$.theme.set` call and in `e.props`, and move `overrideColorScheme` into `backdrop` as `colorScheme`.
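
The two shapes are easier to compare side by side. In this minimal sketch, `themeFor`, `sceneOf`, and the `isOlder` flag are hypothetical, and working out which release is running is left to your mod.

```javascript
// Hypothetical helper: build the argument for $.theme.set
// isOlder is a hypothetical flag that is true before v2.1.323
function themeFor(name, isOlder) {
  return isOlder
    ? { backdrop: { id: name, colorScheme: 'dark' } }
    : { backdrop: { scene: name }, overrideColorScheme: 'dark' }
}

// Hypothetical helper: read the backdrop's name from e.props on either release
function sceneOf(props) {
  return props.scene ?? props.id
}
```

With these helpers, the calls become `$.theme.set(themeFor('night-sky', isOlder))` and `sceneOf(e.props) !== 'night-sky'`.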

To try the example, put this code in a [mod](/docs/en/plugins/mods/create#write-a-mod-yourself) saved [under `~/.claude/skills/`](/docs/en/plugins/create#scaffold-a-plugin-that-loads-every-session) and start a new local session in the Desktop app's Code tab. To take the backdrop off, run `/plain` at the Claude Code prompt. The transcript shows `the theme is cleared` after the mod's name, as in `night-sky: the theme is cleared` for a mod named `night-sky`.

Check what `backdrop` takes, what the call's result tells you, and what other mods can change:

* **The `backdrop` fields**: `scene` is a [name](/docs/en/plugins/mods/reference#limits) you choose for a backdrop your hook draws. For the other fields and `overrideColorScheme`, see [the types for your build](/docs/en/plugins/mods/create#get-the-types-for-your-build).
* **Whether the backdrop is drawn**: `$.theme.set` resolves with `isDrawn: true` when an app connected to the session says it draws backdrops. Otherwise `isDrawn` is `false` and `reason` says why.
* **One theme for each session**: a mod that calls `$.theme.set` replaces the session's backdrop, [colors](#change-the-colors-of-the-desktop-app), [message style](#style-messages-in-the-desktop-app), and [sound](#add-sound-to-a-theme), and a mod that calls `$.theme.clear()` removes them, whichever mod set them. Call `$.theme.clear()` only when the user asks for it.
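
A command that sets the backdrop can use `isDrawn` to tell the user when nothing will show, as in a terminal session. This is a minimal sketch, and the `/night-sky` command and the `registerNightSky` helper are hypothetical:

```javascript
// Hypothetical helper: call registerNightSky(on) from inside register(on)
function registerNightSky(on) {
  on('session.start', async ($, e, next) => {
    await $.command.register({ name: 'night-sky', description: 'Put the backdrop on' })
    return next(e)
  })

  on('command.run', { command: 'night-sky' }, async ($) => {
    // This replaces the session's theme, whichever mod set it
    const result = await $.theme.set({ backdrop: { scene: 'night-sky' } })
    // Stay quiet when an app draws the backdrop, and explain when none does
    return result.isDrawn ? {} : { text: 'No backdrop drawn: ' + result.reason }
  })
}
```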

If a backdrop you draw with an [`Svg`](/docs/en/plugins/mods/reference#elements) element is blank in the Desktop app, check its markup against the [backdrop `Svg` limits](/docs/en/plugins/mods/reference#limits).

### Animate a backdrop with a shader

To make a [backdrop](#put-a-backdrop-behind-the-conversation) that moves and follows the user's pointer in the Desktop app's Code tab, wrap an `Svg` in a [`Shader`](/docs/en/plugins/mods/reference#elements) element. The element names a shader file, which is code that computes each pixel's color on the GPU. The app draws the result over the `Svg`. `Shader` requires Claude Code v2.1.326 or later in the Code tab, so [check the version there](/docs/en/desktop#claude-code-version-in-the-code-tab) first.

These steps create a mod named `glow`. It draws a light under the pointer, and a click on the backdrop changes the color of the light.

**1. Save the manifest and hooks.json**

From [Write a mod yourself](/docs/en/plugins/mods/create#write-a-mod-yourself), save `.claude-plugin/plugin.json` and `hooks/hooks.json` in `~/.claude/skills/glow/`, and change `first-mod` to `glow` in both files. A mod [under `~/.claude/skills/`](/docs/en/plugins/create#scaffold-a-plugin-that-loads-every-session) loads when you start a session.

**2. Write the shader**

Save this file as `~/.claude/skills/glow/hooks/glow.ts`. Claude Code provides the `claude-code/shader` module it imports.

The shader draws a light around the pointer, blue when `warm` is `0` and orange when it's `1`:

```typescript glow/hooks/glow.ts theme={null}
import {
  length, max, min, mix, picture, pointers, shader, smoothstep, values, vec2, vec3, vec4,
} from 'claude-code/shader'

// Declare each number the mod sets through the Shader's values, with its range
const { warm } = values({ warm: [0, 1] })

// This function runs once for every pixel and returns that pixel's color
const glow = picture(pixel => {
  let light = 0
  // The loop sees the mouse, each finger, and for one second each pointer that lifted
  // A mouse that rests for half a second counts as lifted
  for (const pointer of pointers) {
    // Subtracting two positions subtracts their x and their y, in points
    // The result is typed as a plain number, so vec2() marks it as a position again
    const near = smoothstep(200, 0, length(vec2(pixel.point - pointer.at)))
    // A pointer fades in over a quarter second, then out as gone counts from 0 to 1
    const fade = min(pointer.age * 4, 1) * (1 - pointer.gone)
    light = max(light, near * near * fade)
  }
  const color = mix(vec3(0.25, 0.55, 1), vec3(1, 0.45, 0), warm)
  const alpha = 0.7 * light
  // The color is premultiplied: red, green and blue are multiplied by alpha
  return vec4(color * alpha, alpha)
})

// A shader runs its passes in order, and this one has a single pass
export default shader({ passes: [glow] })
```
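
To get a feel for the numbers before you tune them, you can repeat the arithmetic for one pixel and one pointer in plain JavaScript. This sketch isn't part of the mod. It assumes the module's `smoothstep` and `mix` follow the usual shader definitions, and `glowAt` is a hypothetical name.

```javascript
// Assumption: the usual definition, a clamped ratio eased by t * t * (3 - 2t)
function smoothstep(edge0, edge1, x) {
  const t = Math.min(Math.max((x - edge0) / (edge1 - edge0), 0), 1)
  return t * t * (3 - 2 * t)
}

// Assumption: the usual linear blend from a to b
const mix = (a, b, t) => a + (b - a) * t

// Hypothetical helper: the premultiplied [r, g, b, a] for one pointer
function glowAt(distance, age, gone, warm) {
  // 1 at the pointer, falling to 0 at 200 points away
  const near = smoothstep(200, 0, distance)
  // Rises over a quarter second, then falls as gone goes from 0 to 1
  const fade = Math.min(age * 4, 1) * (1 - gone)
  const alpha = 0.7 * near * near * fade
  const blue = [0.25, 0.55, 1]
  const orange = [1, 0.45, 0]
  // Blend the two colors, then multiply each channel by alpha
  const rgb = blue.map((value, i) => mix(value, orange[i], warm) * alpha)
  return [...rgb, alpha]
}
```

At 100 points from a pointer that has fully faded in, `near` is 0.5, so alpha is 0.7 × 0.5 × 0.5 = 0.175. Squaring `near` keeps the light bright at the center and makes it drop off faster toward the edge.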

**3. Draw the backdrop**

Save this file as `~/.claude/skills/glow/hooks/register.js`. The mod sets the theme when a session starts, and draws a `Shader` with one `Svg` child.

The mod's [`ui.pointer`](/docs/en/plugins/mods/reference#interface) hook runs after a click, flips `warm`, and asks for a redraw:

```javascript glow/hooks/register.js theme={null}
const STILL =
  '<svg xmlns="http://www.w3.org/2000/svg"' +
  ' viewBox="0 0 1 1" preserveAspectRatio="none">' +
  '<rect width="1" height="1" fill="#1a3a9c"/>' +
  '</svg>'

let warm = 0

export function register(on) {
  on('session.start', async ($, e, next) => {
    // The scene is a name you choose for the backdrop your hook draws
    await $.theme.set({ backdrop: { scene: 'glow' }, overrideColorScheme: 'dark' })
    return next(e)
  })

  on('ui.render', { component: 'Backdrop' }, async ($, e, next) => {
    // This hook runs for every mod's backdrop, so pass on the others
    if (e.props.plugin !== $.plugin.name || e.props.scene !== 'glow') return next(e)
    const { Shader, Svg } = $.ui.resolve(e)
    // module must be a string literal, relative to this file
    return Shader({
      module: './glow.ts',
      values: { warm },
      children: [Svg({ source: STILL, alt: 'A dark blue background' })],
    })
  })

  on('ui.pointer', async ($, e, next) => {
    warm = 1 - warm
    $.ui.invalidate('ui.render')
    return next(e)
  })
}
```

**4. Check the shader**

This step is optional and needs [the CLI](/docs/en/quickstart), which has its own version number. Go to `~/.claude/skills/` in your shell, run `claude plugin validate ./glow`, and look for `shader hooks/glow.ts: runs on any GPU` in the output. If the output names a line in `glow.ts` as an error, fix that line.

A CLI older than v2.1.326 reports `"ui.pointer" is not an event`. If yours does, [update it](/docs/en/setup#update-claude-code) and run the command again.

**5. Try the backdrop**

Start a new local session in the Code tab by sending a message. The background turns dark blue. If it doesn't, turn off any other mod that sets a theme and start a new session, because a session has [one theme](#put-a-backdrop-behind-the-conversation). If the background still doesn't change, [find out why the mod does nothing](/docs/en/plugins/mods/troubleshoot#find-out-why-a-mod-does-nothing).

Move the pointer. A blue light follows it, and fades when you stop. If no light appears, see [Fix a backdrop that shows only the `Svg`](#fix-a-backdrop-that-shows-only-the-svg).

Click the empty space beside the conversation, then move the pointer again. The light is now orange. If it's still blue, answer any permission prompt or question from Claude, then click once away from messages and buttons, without holding or dragging, and move the pointer.

While you move the pointer, compare the orange light with this one:

![A conversation in the Code tab on a blue backdrop that is darker behind the messages, with an orange light around the pointer in the empty space on the left.](https://mintcdn.com/claude-code/dPifexZooABIGKLL/images/mods-glow-orange.png?fit=max\&auto=format\&n=dPifexZooABIGKLL\&q=85\&s=94a1bfd2d6c7c11826996b6762c26557)

To try a change, save `glow.ts` or `register.js`, and the mod reloads in the running session. If the change doesn't show within a few seconds, send a message to load it. To turn the mod off, move `glow` out of `~/.claude/skills/` and start a new session.

Follow these rules for pointer input, the shader, and the `Svg` when you build on the example:

* **Clicks**: your mod gets `ui.pointer` when it has set the theme and the user clicks a part of the backdrop that the app doesn't cover. The app sends two clicks a second at most and drops the rest. To draw a press effect without changing your mod's state, use `pointer.down * (1 - pointer.gone)` in the shader, which is `1` during a press and then fades.
* **Click position**: `e.x` and `e.y` run from `0` to `1`, starting at the backdrop's top left. In the shader, `pixel.uv` has the same scale and starts at the bottom left. To draw at the click, send `e.x` and `1 - e.y` through `values`.
* **Movement**: read pointer movement from `pointers` in the shader, because moving the pointer doesn't fire `ui.pointer`. For motion over time, import `time`, the seconds since the shader started.
* **Presses**: to time an effect from a press, check every pointer in the loop for `down` at `1` and read its `age`, the seconds since the press. A press arrives as a new pointer, so it isn't always first in `pointers`.
* **`values`**: declare up to eight numbers in the shader file, and set them with the `values` prop. When your mod's state changes, call `$.ui.invalidate('ui.render')` to send the new numbers.
* **The shader file**: write a subset of TypeScript without `while` loops, recursion, or imports from other files. For the full rules and the functions you can call, [get the type definitions with the CLI](/docs/en/plugins/mods/create#get-the-types-for-your-build) and search them for `claude-code/shader`.
* **The `Svg`**: draw it as a finished picture, because users see it alone when the shader can't run.
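
The click position and `values` rules above can be combined in a minimal sketch that stores the last click in the shader's coordinates. The names `click`, `clickX`, `clickY`, `toShaderClick`, and `onPointer` are hypothetical, and the sketch assumes that your shader file declares `clickX` and `clickY` among its values:

```javascript theme={null}
// Hypothetical names: the shader file is assumed to declare clickX and clickY
let click = { clickX: 0.5, clickY: 0.5 }

// e.y starts at the top and pixel.uv starts at the bottom, so flip y
function toShaderClick(e) {
  return { clickX: e.x, clickY: 1 - e.y }
}

// Store the click, then ask for a redraw so the shader gets the new numbers
async function onPointer($, e, next) {
  click = toShaderClick(e)
  $.ui.invalidate('ui.render')
  return next(e)
}
```

Register the handler with `on('ui.pointer', onPointer)`, and spread the stored numbers into the prop, as in `values: { ...click }`.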

#### Fix a backdrop that shows only the `Svg`

Check reduced motion first, because it keeps every shader from running. Then check the other causes in this list:

* **Reduced motion is on**: if you don't need reduced motion, turn it off in your system settings and set **Motion** to **System** in the Desktop app's **Settings > General**.
* **The shader file breaks a rule**: in your shell, run `claude plugin validate` on the mod's directory and fix the line the output names.
* **The shader is too heavy for the GPU**: if `claude plugin validate` prints `needs a fast GPU`, simplify the shader until the output says `runs on any GPU`. Start with the lines the output ranks as costing the most.
* **The `Svg` holds content that blocks shaders**: replace the `Svg` source with `STILL` from the [`glow` example](#animate-a-backdrop-with-a-shader). If the shader then runs, restore your source without the content that blocks it, such as a lighting filter or `feTile`.
* **A shader from any mod ran and then stopped**: after the app stops a shader for flashing or running too slowly, it starts no shader for up to five minutes. Keep large changes in brightness or color under three a second, or simplify a slow shader. Then wait five minutes and start a new session.

### Change the colors of the Desktop app

To change the colors of the Desktop app's Code tab with a mod, [ask Claude for one](#ask-claude-for-a-colors-mod) or [write one yourself](#write-a-colors-mod-yourself). Both ways require Claude Code v2.1.324 or later in the Code tab, so [check the version there](/docs/en/desktop#claude-code-version-in-the-code-tab) first. Claude Code in the terminal keeps its own colors.

#### Ask Claude for a colors mod

**1. Describe the colors**

Start a local session in the Code tab and tell Claude which colors you want. For example, enter `make a mod that makes the app cream in light mode and dark brown in dark mode`. Claude writes the mod's files.

**2. Approve the mod**

Answer the questions Claude Code asks about the mod's files and hot reloading. For what each answer does, see [Ask Claude for a mod](/docs/en/plugins/mods/create#ask-claude-for-a-mod).

**3. Check the colors**

The Code tab changes color when the mod loads. To adjust a color, tell Claude what to change. If nothing changes, see [Fix missing mod colors](#fix-missing-mod-colors-in-the-desktop-app).

#### Write a colors mod yourself

`makeColors` is a function that builds a theme from a few hex colors. These steps create a mod named `paper` that uses it.

**1. Have Claude copy makeColors**

Start a local session in the Code tab, and enter `copy make-colors.js and make-colors.d.ts from your plugin-authoring skill into ~/.claude/skills/paper/hooks/`. Check that both files are in that directory.

**2. Save the manifest and hooks.json**

From [Write a mod yourself](/docs/en/plugins/mods/create#write-a-mod-yourself), save `.claude-plugin/plugin.json` and `hooks/hooks.json` in `~/.claude/skills/paper/`, and change `first-mod` to `paper` in both files. A mod [under `~/.claude/skills/`](/docs/en/plugins/create#scaffold-a-plugin-that-loads-every-session) loads when you start a session.

**3. Write the code**

Save this file as `~/.claude/skills/paper/hooks/register.js`. When a session starts, the code calls `$.theme.set` with the colors for light mode and dark mode:

```javascript theme={null}
import { makeColors } from './make-colors.js'

const { theme } = makeColors({
  label: 'Paper',
  // surface-0 is the background, text-primary is the main text, and text-muted is the faint text
  light: {
    gray: { anchors: { 'surface-0': '#efe6d3', 'text-primary': '#2a241d', 'text-muted': '#6a5f50' } },
  },
  dark: {
    gray: { anchors: { 'surface-0': '#1f1a15', 'text-primary': '#f0e7d7', 'text-muted': '#aca08d' } },
  },
})

export function register(on) {
  on('session.start', async ($, e, next) => {
    await $.theme.set({ colors: theme })
    return next(e)
  })
}
```

To use your own colors, replace the hex values with other six-digit hex colors.

**4. Check the colors**

Start a new local session in the Code tab. With the example's values, the background is cream in light mode and dark brown in dark mode. If nothing changes, see [Fix missing mod colors](#fix-missing-mod-colors-in-the-desktop-app).

#### Color the title bar of a session window

To tint the title bar of a session [in its own window](/docs/en/desktop#work-in-parallel-with-sessions), add a six-digit hex color named `bg-title-bar` to the light and dark colors that [`makeColors`](#write-a-colors-mod-yourself) returns. This requires [Claude Desktop v19.28495.1 or later](/docs/en/desktop#check-your-version). With a [third-party provider](/docs/en/third-party-integrations), the title bar color requires v19.56994.1 or later.

This example tints the title bar blue in the `paper` mod from [Write a colors mod yourself](#write-a-colors-mod-yourself). In that mod's `register.js`, add these lines right after the `makeColors` call:

```javascript theme={null}
Object.assign(theme.inputs.light, { 'bg-title-bar': '#1d5fd1' })
Object.assign(theme.inputs.dark, { 'bg-title-bar': '#7fb0ff' })
```

Start a new local session, then open it in its own window. The title bar is a faint blue, because the app uses only a little of the color. If it stays gray, see [Fix missing mod colors](#fix-missing-mod-colors-in-the-desktop-app).

To override the mod's tint, choose a color or no color with the **Window options** button in the window's title bar.

### Fix missing mod colors in the Desktop app

If you use a [third-party provider](/docs/en/third-party-integrations) instead of a Claude account in [Claude Desktop v5.11492.5 or earlier](/docs/en/desktop#check-your-version), the Code tab keeps its own colors, so skip these checks. Otherwise, if a mod's colors don't appear in the Code tab, or if they disappear, check for these causes:

* **Old version**: [update the Desktop app](/docs/en/desktop#claude-code-version-in-the-code-tab), restart it, and start a new local session in the Code tab. If Claude wrote the mod, ask for it again there.
* **Mod not loaded**: if Claude wrote the mod, see when it loads in [Ask Claude for a mod](/docs/en/plugins/mods/create#ask-claude-for-a-mod). If you wrote it, compare your files and their paths with [Write a colors mod yourself](#write-a-colors-mod-yourself).
* **Refused theme**: ask Claude to run the mod's [`makeColors`](#write-a-colors-mod-yourself) call. If the call throws an error, or its `problems` list has an entry that starts `Desktop won't paint this theme`, have Claude fix the theme. If you installed the mod, send what Claude finds to its author.
* **Another `$.theme` call**: when any mod in the session calls `$.theme.set` or `$.theme.clear()`, the colors, [backdrop](#put-a-backdrop-behind-the-conversation), [message style](#style-messages-in-the-desktop-app), and [sound](#add-sound-to-a-theme) from an earlier call disappear. In your own mod, pass every part of the theme in the same `$.theme.set` call. Use one mod at a time that sets a theme.
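
In your own mod, you can also run the refused theme check in code. This minimal sketch assumes that `makeColors` returns `problems` next to `theme` and that each entry is a string. The names `refusals` and `logRefusals` are hypothetical:

```javascript theme={null}
const REFUSED = "Desktop won't paint this theme"

// Assumption: problems is the list of strings that makeColors returns
function refusals(problems = []) {
  return problems.filter(problem => String(problem).startsWith(REFUSED))
}

// Hypothetical helper: write each refusal to the transcript
function logRefusals($, problems) {
  for (const problem of refusals(problems)) $.ui.log(problem)
}
```

Under that assumption, read both values with `const { theme, problems } = makeColors(...)`, and call `logRefusals($, problems)` in the `session.start` hook before `$.theme.set`.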

### Remove mod colors from the Desktop app

To take a mod's colors off the Code tab, turn off the mod first. A mod that's still on can set its colors again.

**1. Turn off the mod**

* **Claude wrote the mod**: move its directory out of the [mods folder](/docs/en/plugins/mods/create#ask-claude-for-a-mod) of the session where Claude wrote it.
* **You put the mod under `~/.claude/skills/`**: move its directory, such as `~/.claude/skills/paper/`, to a place outside `~/.claude/skills/`.
* **You installed the mod**: in the Desktop app, [disable or uninstall its plugin](/docs/en/desktop#install-plugins) from **Manage plugins**. If you don't see **Manage plugins** and you have [the CLI](/docs/en/quickstart), you can [disable or uninstall a marketplace plugin from your shell](/docs/en/plugins/install#manage-plugins-from-your-shell).

**2. Start a new session**

Start a new local session in the Code tab.

**3. Remove colors that stay**

If the colors are still there, open **Settings** from the Code tab, and search there for `code appearance`. Open the result, and select **Remove colors**.

### Style messages in the Desktop app

To give messages in the Desktop app's Code tab their own bubbles, font, and text size, write a mod that calls `$.theme.set` with a `style` object. This requires Claude Code v2.1.329 or later in the Code tab, so [check the version there](/docs/en/desktop#claude-code-version-in-the-code-tab) first. The terminal, the VS Code extension, and the mobile app show messages without the style.

This mod sets a serif font for messages and puts each message in a rounded bubble. If `$.theme.set` rejects the style, the mod writes the error to the transcript:

```javascript theme={null}
const style = {
  Text: { fontFamily: ['serif'], fontSize: 15, lineHeight: 22 },
  // The corners run top left, top right, bottom right, bottom left
  UserMessage: { backgroundColor: '#1d5fd1', color: '#ffffff', radius: [18, 18, 4, 18], padding: 12 },
  AssistantMessage: { backgroundColor: '#e9e9ec', color: '#1c1c1f', radius: [18, 18, 18, 4], padding: 12 },
}

export function register(on) {
  on('session.start', async ($, e, next) => {
    try {
      await $.theme.set({ style })
    } catch (error) {
      $.ui.log(error.message)
    }
    return next(e)
  })
}
```

To try the example:

**1. Save the mod**

Save the code as `~/.claude/skills/bubbles/hooks/register.js`. From [Write a mod yourself](/docs/en/plugins/mods/create#write-a-mod-yourself), save `.claude-plugin/plugin.json` and `hooks/hooks.json` in `~/.claude/skills/bubbles/`, and change `first-mod` to `bubbles` in both files.

**2. Turn off other theme mods**

[Turn off any other mod](#remove-mod-colors-from-the-desktop-app) that calls `$.theme.set`, because each call replaces the whole theme. To use a style and colors together, see [Combine a style with colors or a backdrop](#combine-a-style-with-colors-or-a-backdrop).

**3. Check the style**

Start a new local session in the Code tab and send a message. Your message appears in a blue bubble and Claude's reply in a light gray one, both in a serif font. If nothing changes, see [Fix a missing message style](#fix-a-missing-message-style-in-the-desktop-app).

To take the style off, move `~/.claude/skills/bubbles/` out of `~/.claude/skills/` and start a new session.

#### Combine a style with colors or a backdrop

To use a message style with [colors](#write-a-colors-mod-yourself) or a [backdrop](#put-a-backdrop-behind-the-conversation), pass them all in one call from one mod, as in `$.theme.set({ colors: theme, style })`. Claude Code versions before v2.1.329 reject a call that includes `style` or [`sound`](#add-sound-to-a-theme). To keep your colors and backdrop on those versions, catch the error, log it, and repeat the call without `style` and `sound`.
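
A minimal sketch of that fallback follows. The helper name `setThemeWithFallback` is hypothetical, and the sketch retries after any error instead of checking the version:

```javascript theme={null}
// Hypothetical helper: parts holds every part of the theme, such as colors, backdrop, style, and sound
async function setThemeWithFallback($, parts) {
  try {
    await $.theme.set(parts)
  } catch (error) {
    $.ui.log(error.message)
    // Leave out the two parts that versions before v2.1.329 reject
    const { style, sound, ...rest } = parts
    await $.theme.set(rest)
  }
}
```

Call it from the `session.start` hook, as in `await setThemeWithFallback($, { colors: theme, style })`. If the error came from `colors` or `backdrop`, the second call is likely to fail too.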

#### Choose which parts of the conversation to style

Each key in the `style` object you pass to `$.theme.set` names a part of the conversation.

| Key | What it styles | What you can set |
| :- | :- | :- |
| `Text` | The words of your messages and Claude's replies, where `UserMessage` or `AssistantMessage` doesn't set the same property | Text properties |
| `Heading` | Headings in Claude's replies, which otherwise use the reply's font | Text properties |
| `UserMessage` | Your messages | Text properties, box properties, and `rotate` |
| `AssistantMessage` | Each block of text in Claude's replies | Text properties, box properties, and `rotate` |
| `ToolUse` | A tool call's row | `color`, `fontFamily`, and box properties |

Other parts, such as permission prompts, the questions Claude asks in a dialog, code blocks, and the prompt box, keep the app's look.

These labels show where each key applies in a conversation styled by the [`bubbles` example](#style-messages-in-the-desktop-app), which sets `Text`, `UserMessage`, and `AssistantMessage`:

![A conversation in the Code tab with labels that point at its parts: UserMessage at a blue bubble, AssistantMessage at two light gray bubbles, ToolUse at a Read row, Heading at a heading, and Text at the words in both kinds of bubble.](https://mintcdn.com/claude-code/dPifexZooABIGKLL/images/mods-message-style-parts-light.png?fit=max\&auto=format\&n=dPifexZooABIGKLL\&q=85\&s=60af8bc72b3b56592bb57cf99e141f13)

Write sizes as numbers of points, such as `lineHeight: 22`. For the format and range of every value, see `ThemeStyle` in [the types for your build](/docs/en/plugins/mods/create#get-the-types-for-your-build).

* **Text properties**: `color`, `fontFamily`, `fontSize`, `fontWeight`, `italic`, `letterSpacing`, and `lineHeight`. Write `fontFamily` as a one-item list, such as `['serif']`. The item must be `sans`, `serif`, `mono`, `cursive`, or `code`, and `$.theme.set` rejects any other value. Use `code` for the app's code font.
* **Box properties**: `backgroundColor`, `radius`, `borderColor`, `borderWidth`, `shadow`, `fill`, and padding such as `padding` or `paddingTop`. Write a shadow as `{ x: 0, y: 2, blur: 8, color: 'rgba(0, 0, 0, 0.15)' }`. Use `fill` to draw a gradient or a vector drawing behind the text, as in `{ gradient: { stops: ['#dbe8ff', '#c4d6f5'] } }`.
* **`rotate`**: the number of degrees to tilt a message, from `-3` to `3`.
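
This sketch shows how the three kinds of property might fit together in one `style` object. The shadow and gradient come from the list above. The other colors and sizes are assumptions, so check them against `ThemeStyle`:

```javascript theme={null}
// Assumption: these colors and sizes are sample values inside the allowed ranges
const style = {
  // Text properties only
  Heading: { fontFamily: ['sans'], fontSize: 18 },
  // Text properties, box properties, and rotate
  AssistantMessage: {
    color: '#1c1c1f',
    fill: { gradient: { stops: ['#dbe8ff', '#c4d6f5'] } },
    shadow: { x: 0, y: 2, blur: 8, color: 'rgba(0, 0, 0, 0.15)' },
    padding: 12,
    rotate: -1,
  },
  // color, fontFamily, and box properties only
  ToolUse: { color: '#1c1c1f', fontFamily: ['code'], backgroundColor: '#e9e9ec', padding: 8 },
}
```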

To vary the bubbles, set `UserMessage` or `AssistantMessage` to a list of up to four objects. Each message gets one of the objects, in no set order, and keeps it.
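
One way to build such a list is to share the base properties and change one value. In this sketch, the name `bubble` and the three angles are assumptions:

```javascript theme={null}
// Hypothetical base bubble that every variant shares
const bubble = { backgroundColor: '#1d5fd1', color: '#ffffff', padding: 12 }

const style = {
  // Three variants that differ only in tilt, within the limit of four objects
  UserMessage: [-2, 0, 2].map(rotate => ({ ...bubble, rotate })),
}
```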

#### Set message colors for light mode and dark mode

To give messages different colors in light mode and dark mode, add these message colors to `inputs.light` and `inputs.dark` in the theme that [`makeColors`](#write-a-colors-mod-yourself) returns:

* **Your messages**: `bg-user-message` for the bubble and `text-user-message` for the text
* **Claude's replies**: `bg-assistant-message` for the bubble and `text-assistant-message` for the text

Before you add them to a mod that passes `style`, remove `color` and `backgroundColor` from the matching `UserMessage` or `AssistantMessage`, because those properties take precedence over message colors.
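
You can delete those two properties by hand, or drop them in code. This minimal sketch uses a hypothetical `withoutColors` helper that accepts either one object or a list of bubble variants:

```javascript theme={null}
// Hypothetical helper: copy a message style without color and backgroundColor
function withoutColors(part) {
  if (Array.isArray(part)) return part.map(withoutColors)
  const { color, backgroundColor, ...rest } = part
  return rest
}

const userMessage = { backgroundColor: '#1d5fd1', color: '#ffffff', padding: 12 }

// The padding stays, and the theme's message colors can now apply
const style = { UserMessage: withoutColors(userMessage) }
```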

This example colors your messages in the `paper` mod from [Write a colors mod yourself](#write-a-colors-mod-yourself). In that mod's `register.js`, add these lines between the `makeColors` call and the `register` function:

```javascript theme={null}
Object.assign(theme.inputs.light, { 'bg-user-message': '#d9c4a0', 'text-user-message': '#2a241d' })
Object.assign(theme.inputs.dark, { 'bg-user-message': '#4a3a2b', 'text-user-message': '#f0e7d7' })
```

Put `paper` under `~/.claude/skills/`, and move other theme mods, such as `bubbles`, out of that directory. Start a new local session and send a message. Your bubble is tan in light mode and brown in dark mode. If it isn't, see [Fix missing mod colors](#fix-missing-mod-colors-in-the-desktop-app) and [Fix a missing message style](#fix-a-missing-message-style-in-the-desktop-app).

#### Fix a missing message style in the Desktop app

If all or part of a message style doesn't appear in the Code tab, check for these causes:

* **Mod not loaded**: [find out why the mod does nothing](/docs/en/plugins/mods/troubleshoot#find-out-why-a-mod-does-nothing).
* **Rejected call**: catch the error from `$.theme.set` and write it to the transcript, as the [example](#style-messages-in-the-desktop-app) does. If the error includes `theme.set does not know the attribute "style"`, [update Claude Code](/docs/en/plugins/mods/overview#turn-mods-on-or-off) in the app that shows the error. If it names a property, as in `style.Text.fontSize is a number of points, 11 to 28`, change that property's value.
* **Another `$.theme` call**: if any mod in the session calls `$.theme.clear()`, or calls `$.theme.set` without your `style`, the style disappears. In your own mod, [pass the whole theme in one call](#combine-a-style-with-colors-or-a-backdrop). Turn off any other mod that sets a theme.
* **Low contrast**: when text has less than 3:1 contrast with its background, that message, heading, or tool row shows in the app's own colors. `$.theme.set` reports no error. Pick colors that are further apart, and check both light mode and dark mode.
* **Backdrop**: over a [backdrop](#put-a-backdrop-behind-the-conversation), a text color shows only on a background that's solid or nearly solid. Set a solid `backgroundColor` on `UserMessage`, `AssistantMessage`, and `ToolUse` wherever you color their text, including through `Text` or `Heading`.
* **Accessibility settings**: with higher contrast turned on in the app or the operating system, messages show without the style. With an accessibility font such as OpenDyslexic, messages keep that font. To see the whole style, turn these settings off.
* **Open prompt**: a new style waits while a permission prompt or a question from Claude is on screen. Answer it to see the style.

### Add sound to a theme

To give your theme background sound and short sounds for events in the Desktop app's Code tab, pass `sound` to [`$.theme.set`](/docs/en/plugins/mods/reference#mods-api-methods). `sound` requires Claude Code v2.1.329 or later in the Code tab, so [check the version there](/docs/en/desktop#claude-code-version-in-the-code-tab) first. The terminal, the VS Code extension, and the mobile app play no theme sound.

You describe each sound as layers of tones and noise, with no audio file, and the Desktop app makes the audio.

This mod sets dark mode, plays soft noise in the background, and plays three bell notes when Claude finishes a turn:

```javascript theme={null}
// The rest of the theme, which still works without sound
const look = { overrideColorScheme: 'dark' }

const sound = {
  ambience: {
    // A layer with drone: true plays without a break
    // A layer with scatter plays now and then
    // gain is how loud a layer is, from 0 to 1
    layers: [{ wave: 'brown', drone: true, gain: 0.2 }],
  },
  cues: {
    done: {
      // step is the seconds from one note to the next
      layers: [{ wave: 'bell', notes: ['C5', 'E5', 'G5'], step: 0.15, gain: 0.3 }],
    },
  },
}

export function register(on) {
  on('session.start', async ($, e, next) => {
    try {
      await $.theme.set({ ...look, sound })
    } catch (error) {
      // A refused call sets nothing, so set the theme again without sound
      $.ui.log(error.message)
      await $.theme.set(look)
    }
    return next(e)
  })
}
```

For the other waves, fields, and ranges, see `ThemeSound` in [the types for your build](/docs/en/plugins/mods/create#get-the-types-for-your-build). To hear the example:

**1. Start a session**

Put the code in a [mod](/docs/en/plugins/mods/create#write-a-mod-yourself), and save the mod's directory [under `~/.claude/skills/`](/docs/en/plugins/create#scaffold-a-plugin-that-loads-every-session) so that it loads when you start a session. In the Code tab, send a first message to [start a local session](/docs/en/desktop#start-a-session). If no speaker button appears in the session's title bar, see [Fix a missing speaker button](#fix-a-missing-speaker-button).

**2. Turn on theme sound**

If the speaker button is crossed out, select it. The three notes play once to confirm that sound is on, and the noise fades in.

With sound on, the speaker icon turns blue:

![The speaker button with a blue icon, and a menu arrow to its right.](https://mintcdn.com/claude-code/dPifexZooABIGKLL/images/mods-theme-sound-button.png?fit=max\&auto=format\&n=dPifexZooABIGKLL\&q=85\&s=f2f508f9795418eb8b3831331ed9e83c)

To change the volume or turn off the noise, open the menu beside the button.

**3. Hear the cue**

Send another message. The three notes play when Claude finishes.

#### When each theme sound plays

Theme sound is off until the user turns it on with the speaker button. It then stays on for other sessions and themes on that device until the user turns it off, signs out, or switches accounts. Choose a `gain` that suits a user who hears your theme as soon as it loads.

The Desktop app plays each sound by itself at these moments, and a mod can't trigger one:

| Sound | When it plays |
| :- | :- |
| `ambience` | While the session's window has focus. It pauses after 10 minutes with no input and resumes at the next input. |
| `cues.send` | The user sends a message |
| `cues.tool` | Claude starts a tool call |
| `cues.compact` | The conversation is compacted |
| `cues.done` | Claude finishes a turn, unless the user stopped it or queued another message |
| `cues.ask` | A permission prompt or a question appears |
| `cues.error` | A turn ends in an error |
| `cues.click` | The user clicks the background where no message, control, or panel covers it |

When the user turns on sound or picks a volume, they also hear one cue. The app plays the first cue that the theme defines, checking in this order: `send`, `done`, `tool`, `compact`, `ask`, `error`.
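
This sketch models that order so that you can tell which cue a user hears first. It isn't the app's code. The name `previewCue` and the note values are assumptions:

```javascript theme={null}
const PREVIEW_ORDER = ['send', 'done', 'tool', 'compact', 'ask', 'error']

// Hypothetical helper: return the name of the first cue the theme defines, or undefined
function previewCue(sound) {
  const cues = sound.cues ?? {}
  return PREVIEW_ORDER.find(name => name in cues)
}

// Assumption: sample notes in the same format as the bell example
const sound = {
  cues: {
    error: { layers: [{ wave: 'bell', notes: ['E4', 'C4'], step: 0.2, gain: 0.3 }] },
    done: { layers: [{ wave: 'bell', notes: ['C5', 'G5'], step: 0.15, gain: 0.3 }] },
  },
}

console.log(previewCue(sound)) // done
```

The order of the keys in `cues` doesn't matter, and `click` isn't in the list.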

Some of the sounds in the table don't play during an unanswered prompt, during speech, or in a window without focus. To hear all of them again:

* **A permission prompt or a question is waiting**: answer it. Until then, only `cues.ask` can play.
* **Dictation, a voice call, or a reply read aloud is in progress**: end it. Until then, the ambience and cues stay silent.
* **The window doesn't have focus**: click in the window. Until then, only `cues.done` can play.

#### Fix a missing speaker button

If the session's title bar shows no speaker button, check your version, whether the mod loaded, and the `$.theme` calls in the session:

* **Old version**: if `/status` in the Code tab shows a version before v2.1.329, [update the Desktop app](/docs/en/desktop#claude-code-version-in-the-code-tab) and start a new local session. On those versions, the call fails with an error such as `theme.set does not know the attribute "sound"`.
* **Mod not loaded**: follow [Find out why a mod does nothing](/docs/en/plugins/mods/troubleshoot#find-out-why-a-mod-does-nothing).
* **Value out of range**: the call fails, so with the example's `catch` block the theme loads without sound. Find the error that the example logs in the transcript, and fix the field it names, as in `sound.cues.done.layers[0].gain is a number, 0 to 1`.
* **Another `$.theme` call**: when any mod makes a later `$.theme.set` call without `sound`, or calls `$.theme.clear()`, the sound disappears. The button disappears too unless the app is showing it for a [`$.audio.play` clip](/docs/en/plugins/mods/troubleshoot#an-audio-clip-doesnt-play). In your own mod, pass `sound` in the same call as the rest of the theme. Turn off any other mod that sets a theme.

## Build a tree from elements

A `ui.render` hook returns an element tree: a description of what to draw, made of boxes, text, and controls nested inside each other.

To get the elements, call `$.ui.resolve(e)` in your hook, as in `const { Box, Text, Button } = $.ui.resolve(e)`. Each element is a function. You pass it props, and you put the elements and strings that go inside it in `children`.
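
This minimal sketch nests a row inside a column to show how the calls form a tree. The function name `drawCounter` and its `count` and `addOne` parameters are hypothetical:

```javascript theme={null}
// Hypothetical helper: a ui.render hook would return what this function returns
function drawCounter($, e, count, addOne) {
  const { Box, Text, Button } = $.ui.resolve(e)
  return Box({
    flexDirection: 'column',
    children: [
      Text({ bold: true, children: ['Counter'] }),
      // A Box inside a Box: the button and the count share one row
      Box({
        flexDirection: 'row',
        columnGap: 2,
        children: [
          Button({ key: 'more', label: 'Add one', onPress: addOne }),
          Text({ children: [`Count: ${count}`] }),
        ],
      }),
    ],
  })
}
```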

These samples show the most common elements and how the terminal draws each one:

> [tab] Text
>
> `Text` draws a string, with optional styling such as `bold` and `color`:
>
> ```javascript theme={null}
> Text({ children: ['This is the first tab.'] })
> ```
>
> ```text theme={null}
> This is the first tab.
> ```

> [tab] Box
>
> `Box` arranges what's inside it, in a row or a column. This one puts a button and a line of text side by side, two columns apart:
>
> ```javascript theme={null}
> Box({
>   flexDirection: 'row',
>   columnGap: 2,
>   children: [
>     Button({ key: 'more', label: 'Add one', onPress: addOne }),
>     Text({ children: ['Count: 0'] }),
>   ],
> })
> ```
>
> ```text theme={null}
> [ Add one ]  Count: 0
> ```

> [tab] Button
>
> `Button` is a control the user can press. It runs your `onPress` callback. With `plain: true` it has no brackets and shows its hotkey:
>
> ```javascript theme={null}
> Button({ key: 'more', label: 'Add one', onPress: addOne })
> Button({ key: 'tab-one', label: 'One', hotkey: '1', plain: true, onPress: showTabOne })
> ```
>
> ```text theme={null}
> [ Add one ]
> 1: One
> ```

> [tab] Input
>
> `Input` is a text field. It runs your `onSubmit` callback with the text when the user presses Enter:
>
> ```javascript theme={null}
> Input({
>   key: 'new-note',
>   label: 'Note',
>   placeholder: 'Type a note and press Enter',
>   value: '',
>   submitLabel: 'add',
>   onSubmit: addNote,
> })
> ```
>
> ```text theme={null}
> Note: Type a note and press Enter
> ```
>
> Set `rows` to 2 or more for [a field that holds several lines](/docs/en/plugins/mods/gallery#input).

The [interface gallery](/docs/en/plugins/mods/gallery) has samples and screenshots of most elements. This table lists the main elements:

| Element | What it draws | Where |
| :- | :- | :- |
| `Box` | A flex container that takes layout props such as `flexDirection`, [`borderStyle`](/docs/en/plugins/mods/reference#box-border-styles), `width`, and `overflowX`. Spacing props such as `columnGap` and `padding` take a number or a [step name](/docs/en/plugins/mods/reference#box-spacing-steps) from `'xs'` to `'xl'`. `overflowX` requires Claude Code v2.1.326 or later. | Everywhere |
| `Text` | Styled text. Takes `color`, `bold`, `dimColor`, `italic`, `wrap`, `maxLines`, and others such as [`weight`](/docs/en/plugins/mods/reference#text-typography). A `color` is a theme key or a color such as `'red'`. A `wrap` is a value such as `'wrap'`, `'truncate'`, `'truncate-start'`, `'truncate-middle'`, `'truncate-end'`, or `'clip'`. `maxLines` and `'clip'` require Claude Code v2.1.326 or later. | Everywhere |
| `Button` | A control that calls `onPress` | Everywhere |
| `Link`, `Code`, `Markdown` | A link with `href` and an optional `label`, a code block, and text formatted the way Claude's replies are. `Markdown` takes its content in a `text` prop, not in `children`, and needs a `key` when you pass `onLinkPress`. | Everywhere |
| `Input`, `Select` | A text field and a dropdown | Terminal, Desktop, VS Code |
| `Shader` | A [backdrop drawn on the GPU](#animate-a-backdrop-with-a-shader) over an `Svg` | Desktop |
| `Svg` | An SVG document | Desktop, VS Code |
| `Client` | A region drawn by a second file of yours, for animation and pointer input. That file gets no mods API. It reaches your hooks by posting data, which arrives as a `ui.message` event. If it fails to load, draw, or run, your hooks receive a [`ui.fault`](/docs/en/plugins/mods/reference#interface) event. | Terminal, Desktop |
| `Raster` | A [grid of colored cells](#draw-a-grid-of-colored-cells) | Terminal |
| `Image` | A [picture](/docs/en/plugins/mods/gallery#image-and-client). In the Desktop app, requires Claude Code v2.1.337 or later [in the Code tab](/docs/en/desktop#claude-code-version-in-the-code-tab). | Terminal, Desktop |

> [!NOTE]
>
> Spacing step names and the `Text` props `size`, `weight`, `mono`, and `tabular` require Claude Code v2.1.299 or later. On an earlier release, a tree that uses one doesn't draw.
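
`Markdown` and `Link` take their content through props other than `children`, as the table describes. This sketch shows both. The name `drawHelp`, the key `'help'`, and the text are hypothetical, and the sketch passes your `onLinkPress` callback through without assuming its arguments:

```javascript theme={null}
// Hypothetical helper: elements is the object that $.ui.resolve(e) returns
function drawHelp(elements, onLinkPress) {
  const { Box, Link, Markdown } = elements
  return Box({
    flexDirection: 'column',
    children: [
      // Markdown reads the text prop, and needs a key because it has onLinkPress
      Markdown({ key: 'help', text: 'See the [docs](https://code.claude.com/docs).', onLinkPress }),
      // label is optional
      Link({ href: 'https://code.claude.com/docs', label: 'Open the docs' }),
    ],
  })
}
```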

If your module is a `.tsx` or `.jsx` file, you can write the tree as JSX. Destructure the elements from `$.ui.resolve(e)` first.

If your drawing doesn't show up, check its tree for a prop an element doesn't take or a child where none goes. A hook that returns such a tree [fails](/docs/en/plugins/mods/events#handle-a-hook-that-fails), and a [`hook skipped` line](/docs/en/plugins/mods/troubleshoot#a-pane-or-band-is-empty) names your mod and the rule the tree broke. For a `Text` in a pane with a prop named `bogusProp`, that line reads:

```text theme={null}
my-mod: ui.render hook skipped: returned the wrong shape (a tree Pane refuses: Text prop "bogusProp" is not allowed)
```

### `Link` in the Desktop app and VS Code

In the Desktop app and the VS Code extension, a `Link` draws as plain text unless its `href` meets these requirements:

* **Scheme and host**: an `https:` URL, or an `http://localhost` URL such as `http://localhost:3000`
* **No `@`**: write an `@` in the path or query as `%40`
* **Spelling**: the same string that `new URL(href).href` returns, except that the `/` after the host can be missing. That rules out an uppercase host, a space, and `:443` on an `https:` URL.

In the terminal, these requirements don't apply.
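
To catch a link that would draw as plain text, you can check an `href` before you draw it. This minimal sketch restates the three requirements as written. It isn't the check the apps run, and `drawsAsLink` is a hypothetical name:

```javascript theme={null}
// Hypothetical helper: true when href meets the three requirements
function drawsAsLink(href) {
  let url
  try {
    url = new URL(href)
  } catch {
    // Not an absolute URL
    return false
  }
  // Scheme and host: https anywhere, or http on localhost
  const isLocal = url.protocol === 'http:' && url.hostname === 'localhost'
  if (url.protocol !== 'https:' && !isLocal) return false
  // No literal @ anywhere in the string
  if (href.includes('@')) return false
  // Spelling: the normalized form, or that form without the / after the host
  if (href === url.href) return true
  const withoutSlash = url.origin + url.href.slice(url.origin.length + 1)
  return url.pathname === '/' && href === withoutSlash
}
```

For example, `https://example.com` and `http://localhost:3000` pass, and `https://Example.com/` and `https://example.com:443/` don't.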

### When a `Client` fails

In the terminal, when the file a `Client` runs fails, a dimmed line such as `my-mod: Client client/spinner.js: boom` takes the `Client`'s place, and the rest of your drawing still shows.

If your mod handles `ui.fault`, Claude Code then [draws the site again](#when-claude-code-redraws-without-being-asked). The event requires Claude Code v2.1.289 or later.

### Draw a grid of colored cells

For a heat map, a sparkline, or a game board in the terminal, draw one `Raster` instead of a `Box` for each cell. A `Raster` takes a `key`, its size in `columns` and `rows`, and `cells`, a base64 string that packs every cell. Each cell is three numbers: the character's code point, its color, and its background color. A color is a 24-bit RGB value, written here in hexadecimal, such as `0xc62828` for a red. The value `0x01000000`, one above that range, means the terminal's default color.

Apps other than the terminal have no `Raster`, so check `e.surface` and draw text there. This pane body draws a heat map three columns wide and two rows tall:

```javascript theme={null}
// The value that means "use the terminal's default color"
const DEFAULT_COLOR = 0x01000000

// Pack rows of [character, color] pairs into the one string a Raster takes
// One cell is three numbers: the character's code point, its color, and its background
function cellsOf(rows) {
  const numbers = rows.flat().flatMap(([char, color]) => [char.codePointAt(0), color, DEFAULT_COLOR])
  return new Uint8Array(Uint32Array.from(numbers).buffer).toBase64()
}

on('ui.render', { component: 'Pane' }, async ($, e, next) => {
  // Draw only in the pane opened with the id 'heat'
  if (e.requestId !== 'heat') return next(e)
  const { Box, Text, Raster } = $.ui.resolve(e)
  // Two rows of three cells, each a block character and its color
  const rows = [
    [['█', 0x2e7d32], ['█', 0xf9a825], ['█', 0xc62828]],
    [['█', 0x2e7d32], ['█', 0x2e7d32], ['█', 0xf9a825]],
  ]
  if (e.surface !== 'terminal') {
    return Text({ children: ['The heat map needs the terminal.'] })
  }
  return Box({
    flexDirection: 'column',
    children: [Raster({ key: 'grid', columns: 3, rows: 2, cells: cellsOf(rows) })],
  })
})
```

In the terminal, the pane shows the grid:

![A pane in the terminal that holds a small grid of colored blocks, two rows of three. The top row is green, amber, and red. The bottom row is green, green, and amber.](https://mintcdn.com/claude-code/dgiVO_Od1X1faduV/images/mods-heat-map.svg?fit=max\&auto=format\&n=dgiVO_Od1X1faduV\&q=85\&s=b91bcce3bad74bc851149133d4acc5d5)

The `rows` array is the part you'd change, and `cellsOf` turns it into the packed string. The hook draws only in a pane whose `id` is `heat`, so open one with `$.ui.open({ id: 'heat' })` from a command, as the [`hello-tabs` example](#build-a-pane-with-tabs) opens its pane.
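
To build `rows` from your own data, map each number to a character and a color. This sketch assumes values from 0 to 1. The thresholds and the names `colorFor` and `heatRows` are made up for illustration:

```javascript theme={null}
// Hypothetical thresholds: pick one of the example's three colors for a value
function colorFor(value) {
  if (value >= 0.8) return 0xc62828 // red
  if (value >= 0.5) return 0xf9a825 // amber
  return 0x2e7d32 // green
}

// Hypothetical helper: turn a grid of numbers into rows of [character, color] pairs
function heatRows(values) {
  return values.map((row) => row.map((value) => ['█', colorFor(value)]))
}
```

With these thresholds, `heatRows([[0.1, 0.6, 0.9], [0.2, 0.3, 0.7]])` returns the same `rows` as the example.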

Each character has to be one cell wide. To animate a `Raster` that's already on screen, call `$.ui.blit` with the pane's `id` as `requestId`, the `Raster`'s `key`, the same size, and new cells. For this example, that's `$.ui.blit({ requestId: 'heat', key: 'grid', columns: 3, rows: 2, cells: cellsOf(newRows) })`. It repaints that one element without running your `ui.render` hook again.
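
One way to animate the grid is to call `$.ui.blit` from a [`$.clock.every`](/docs/en/plugins/mods/api#run-work-in-the-background) timer. This minimal sketch assumes the `heat` pane is already open. The names `rotateLeft` and `animateHeat` and the 500 millisecond interval are hypothetical, and `cellsOf` is the example's function, passed in:

```javascript theme={null}
// The example's rows, moved to the top of the module so the timer can change them
let rows = [
  [['█', 0x2e7d32], ['█', 0xf9a825], ['█', 0xc62828]],
  [['█', 0x2e7d32], ['█', 0x2e7d32], ['█', 0xf9a825]],
]

// Hypothetical helper: move the first cell of each row to the end
function rotateLeft(grid) {
  return grid.map(([first, ...rest]) => [...rest, first])
}

// Hypothetical helper: repaint the Raster twice a second
// Assumes the 'heat' pane is open while the timer runs
function animateHeat($, cellsOf) {
  $.clock.every(500, () => {
    rows = rotateLeft(rows)
    $.ui.blit({ requestId: 'heat', key: 'grid', columns: 3, rows: 2, cells: cellsOf(rows) })
  })
}
```

Remove the `const rows` from the `ui.render` hook so it reads this variable. A later redraw then shows the current frame instead of the first one.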

## Respond to presses and typing

When the user presses a button, types into a field, or picks from a list your mod drew, Claude Code calls that control's callback, which runs in your module. Each control takes its own callbacks:

* **`Button`**: takes `onPress(e)`, where `e.surface` is the app the press came from
* **`Input`**: takes `onSubmit(value)` and `onInput(value)`
* **`Select`**: takes `onSelect(value)` with its choices in `options`, a list of at least one choice with unique values, such as `[{ value: 'sm', label: 'Small' }, { value: 'lg', label: 'Large' }]`
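
As a minimal sketch of a `Select` callback, this function draws the two sizes and shows the last one picked. The names `size` and `drawSizePicker` are hypothetical, and you'd return the function's result from your `ui.render` hook:

```javascript theme={null}
// Hypothetical variable: the last value the user picked
let size = 'sm'

// Hypothetical helper: call it from a ui.render hook with that hook's $ and e
function drawSizePicker($, e) {
  const { Box, Text, Select } = $.ui.resolve(e)
  return Box({
    flexDirection: 'column',
    children: [
      Select({
        key: 'size',
        options: [
          { value: 'sm', label: 'Small' },
          { value: 'lg', label: 'Large' },
        ],
        // Receives the picked choice's value
        onSelect: (value) => {
          size = value
          $.ui.invalidate('ui.render')
        },
      }),
      Text({ children: ['Size: ' + size] }),
    ],
  })
}
```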

### Which controls need a `key`

Give every `Input` and `Select` a `key` prop, such as `key: 'size'`. A `Button` can go without a `key` when it has a `label` prop or a single string child. Its key is then the `label` value or that string.
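
This rule means two buttons with the same label and no `key` share one key. The sketch restates the rule so you can spot such a clash. It isn't Claude Code's own code, and `buttonKey` and `repeatedKeys` are hypothetical names:

```javascript theme={null}
// Hypothetical helper: the key a Button with these props goes by
function buttonKey({ key, label, children }) {
  if (key !== undefined) return key
  if (label !== undefined) return label
  if (Array.isArray(children) && children.length === 1 && typeof children[0] === 'string') {
    return children[0]
  }
  // No key can be derived, so the Button needs one
  return undefined
}

// Hypothetical helper: list each key that more than one button goes by
function repeatedKeys(buttons) {
  const keys = buttons.map(buttonKey).filter((key) => key !== undefined)
  return [...new Set(keys.filter((key, i) => keys.indexOf(key) !== i))]
}
```

For two buttons that both have `label: 'x'` and no `key`, `repeatedKeys` returns `['x']`.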

Tests and other mods identify a control by its key:

* **Tests**: a [test](/docs/en/plugins/mods/test#test-a-drawing) presses or types into a control by its key.
* **Other mods**: Claude Code fires [`ui.press`, `ui.input`, or `ui.select`](/docs/en/plugins/mods/reference#interface) with the control's key in `e.element` before it runs the control's callback. Another mod's hook can also [run for that event](/docs/en/plugins/mods/events#hook-other-mods-drawings-and-controls). That hook sees what the user typed into your `Input` and can change that text or keep your callback from running. The mods API gives that mod no method to press your buttons.

If a message says `needs a key` or `is drawn twice`, [find the cause by that message](/docs/en/plugins/mods/troubleshoot#needs-a-key).

### Keyboard focus and hotkeys

When the user presses a key, Claude Code decides which of your controls it's for and runs that control's callback. Apart from a [digit hotkey on the band or an `action` binding](/docs/en/plugins/mods/reference#look-up), a key reaches your controls only while your pane or band has keyboard focus.

In the [VS Code extension](#draw-in-the-vs-code-extension), buttons have no hotkeys: the user clicks a button or presses Enter on it, and types into fields.

#### How a pane gets keyboard focus

A pane gets keyboard focus when:

* Your mod opens it with `focus: true` from a command or a press
* The user presses Ctrl+X then Tab
* The user clicks it, which in the terminal needs [fullscreen rendering](/docs/en/fullscreen)

Claude Code grants `focus: true` only while the prompt is empty and nothing else has keyboard focus. A pane that opens while the user is typing doesn't take their keystrokes.

#### What each key does

This table lists what a key does while your pane or band has keyboard focus:

| Key | What it does |
| :- | :- |
| Tab | Moves to the next control |
| Up and Down | Move between controls while your drawing fits. When the pane or band has more rows than it can show, they scroll it. In an `Input` in the terminal, they [move between the field's rows](/docs/en/plugins/mods/gallery#input), and from its first or last row they move to the control before or after it. |
| Enter | Presses the focused `Button`, submits the focused `Input`, or picks in a `Select` |
| A button's hotkey | Presses that button. While an `Input` has the focus, every printable key goes to the field. |
| Page Up, Page Down, Home, and End | Scroll your pane or band when it has more rows than it can show |
| Ctrl+X then an arrow key | Resizes your pane. Left or Up gives it more room, and Right or Down gives the room back. A pane beside the transcript stops widening at 45% of the terminal's width. |
| Ctrl+X then X | Closes your pane, even while one of its fields has the focus |
| Ctrl+X then Ctrl+A | [Collapses the band](#when-the-user-collapses-the-band) to one row while a mod draws there, or expands it again. These keys also work while the prompt has the focus. |
| Esc | Returns keyboard focus to the prompt. With `closeOnEscape: true`, it also closes the pane. |
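
For a pane the user opens, types into, and dismisses, you can ask for focus and let Esc close it. `closeOnEscape` is an option of `$.ui.open`, alongside `id` and `focus`. The name `openNotesButton` and the pane id are hypothetical:

```javascript theme={null}
// Hypothetical helper: a button whose press opens a pane with keyboard focus
function openNotesButton($, Button) {
  return Button({
    key: 'open-notes',
    label: 'Notes',
    // closeOnEscape makes Esc close the pane
    onPress: () => $.ui.open({ id: 'notes', focus: true, closeOnEscape: true }),
  })
}
```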

#### Set a hotkey and the first focus

Two props set which key presses a button and which control starts with the focus:

* **`hotkey`**: to let the user press a `Button` with one key, give it a `hotkey` of one digit or one lowercase letter, as in `hotkey: 'a'`
* **`autoFocus`**: to choose which control has the focus when the pane opens, add `autoFocus: true` to it. The prop accepts only `true`, so omit it on the other controls. In the [VS Code extension](#draw-in-the-vs-code-extension), `autoFocus` does nothing: the control draws as if you had left it out, and you don't need to change anything.

How a hotkey shows depends on the button and the app:

| Button | In the terminal | In the Desktop app | In the VS Code extension |
| :- | :- | :- | :- |
| With brackets, the default | `[ Add one ]`, with no hotkey shown | A small key beside the label, or beside the [children](/docs/en/plugins/mods/reference#button-children) if the button has any | The label, and the hotkey does nothing |
| With `plain: true` | `1: One` | A small key beside the label, or beside the children if the button has any | The label, and the hotkey does nothing |

In the terminal, name the key in a bracketed button's label, or use `plain: true`, so the user can see what to press. The [type declarations](/docs/en/plugins/mods/reference#look-up) have the other `Button` rules: `action`, digit hotkeys on the band, and two buttons on one hotkey.
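
One way to name the key only where the app doesn't show it is to check `e.surface`. In this sketch, `addButton` and the `(a)` label format are hypothetical:

```javascript theme={null}
// Hypothetical helper: a bracketed button that names its hotkey in the terminal only
function addButton(Button, surface, onPress) {
  return Button({
    // A fixed key, because the label differs between apps
    key: 'add',
    label: surface === 'terminal' ? 'Add one (a)' : 'Add one',
    hotkey: 'a',
    // This button has the focus when the pane opens
    autoFocus: true,
    onPress,
  })
}
```

Call it from your `ui.render` hook as `addButton(Button, e.surface, onPress)`. The explicit `key` lets a test press the same button on every surface.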

#### When the user collapses the band

In the terminal, while a mod draws in the band, the user can collapse the band to one row to get it out of the way:

* **Click `[-]`**: while the band is expanded, Claude Code draws this mark at the right end of its first row. In [fullscreen rendering](/docs/en/fullscreen), the user clicks it to collapse the band.
* **Press Ctrl+X then Ctrl+A**: this works whether the prompt, the band, or a pane has keyboard focus. The user can [bind other keys](/docs/en/keybindings#above-prompt-actions) to it through the `abovePrompt:toggle` action.

A collapsed band hides everything the mods draw there and shows one dim row instead, which names the keys that expand it as the user has them bound:

```text theme={null}
▸ plugin panel hidden · ctrl+x ctrl+a or click to show
```

The same keys, or in fullscreen rendering a click on the row, expand the band again. Until then, none of its buttons can be pressed. If the band has keyboard focus when the user collapses it, the focus returns to the prompt, and Ctrl+X then Tab skips the band while it's collapsed.

The band stays collapsed until the user expands it, even after `/clear`, and is expanded again the next time Claude Code starts. Your mod can't expand it, so don't make the band the only place your mod shows something the user has to answer. To show that content elsewhere only while the band is collapsed, read `e.props.isCollapsed` in your `ui.render` hook, which keeps running while the band is hidden. `isCollapsed` requires Claude Code v2.1.321 or later.
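
A minimal sketch of that approach records the band's state and lets a pane show the question while the band is collapsed. The band's `ui.render` hook reads `isCollapsed`, and a timer calls `$.ui.invalidate` so the pane picks up the change. The names `trackBand` and `questionRows` are hypothetical:

```javascript theme={null}
// Whether the band was collapsed the last time its hook ran
let bandCollapsed = false

// Hypothetical helper: call it from the band's ui.render hook
function trackBand(e) {
  bandCollapsed = e.props.isCollapsed === true
}

// Hypothetical helper: spread the result into a pane's children
function questionRows(Text, question) {
  return bandCollapsed ? [Text({ children: [question] })] : []
}

// If the module already has a session.start hook, add the $.clock.every line to it
on('session.start', async ($, e, next) => {
  // Every 1000 milliseconds, ask Claude Code to draw your sites again
  $.clock.every(1000, () => $.ui.invalidate('ui.render'))
  return next(e)
})
```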

### Take typed input and draw a row for each item

Many panes are a text field with a list under it. The example in this section is a notes pane: you type a note and press Enter to add it, and each note has an `x` button that deletes it. With two notes added, the terminal draws the pane this way:

```text theme={null}
╭────────────────────────────────────────────────────────✕─╮
│ Note: Type a note and press Enter ⏎ add                  │
│ x buy milk                                               │
│ x call bob                                               │
╰──────────────────────────────────────────────────────────╯
```

The `✕` on the top border is Claude Code's own mark for closing the pane.

The example uses these techniques:

* **Take typed input**: an `Input` calls `onSubmit(value)` with the field's text when the user presses Enter, and `onInput(value)` on every change
* **Draw a list**: map your data to one row each, and give every row's button its own `key`

This hook draws the pane's content:

```javascript theme={null}
// The list the pane draws
let notes = []

on('ui.render', { component: 'Pane' }, async ($, e, next) => {
  // Draw only in the pane opened with the id 'notes'
  if (e.requestId !== 'notes') return next(e)
  const { Box, Text, Button, Input } = $.ui.resolve(e)
  const redraw = () => $.ui.invalidate('ui.render')

  return Box({
    flexDirection: 'column',
    children: [
      Input({
        key: 'new-note',
        label: 'Note',
        placeholder: 'Type a note and press Enter',
        // The text the field starts with
        value: '',
        submitLabel: 'add',
        autoFocus: true,
        // Runs when you press Enter in the field
        onSubmit: async (value) => {
          // Ignore an empty line
          if (!value.trim()) return
          notes = [...notes, value.trim()]
          redraw()
          await $.store.set('notes', notes)
        },
      }),
      // One row for each note: a delete button, then the note's text
      ...notes.map((note, i) =>
        Box({
          flexDirection: 'row',
          columnGap: 1,
          children: [
            Button({
              // A key of its own, so each row's button can be told apart
              key: 'delete-' + i,
              label: 'x',
              plain: true,
              onPress: async () => {
                notes = notes.filter((_, j) => j !== i)
                redraw()
                await $.store.set('notes', notes)
              },
            }),
            Text({ children: [note] }),
          ],
        }),
      ),
    ],
  })
})
```

In the pane, you can add and delete notes:

* **Add a note**: type a line and press Enter. The line appears as a new row, and the field empties.
* **Delete a note**: press Tab until the note's `x` button has the focus, then press Enter. The `x` is the button's label and not a hotkey, so typing the letter doesn't press it.

Each change follows the same render cycle as `hello-tabs`: the callback changes `notes`, calls `redraw`, and saves the list to `$.store`. If your hook draws the pane again while the user is typing a note, the field keeps their text as long as the hook passes the same `value` each time. To replace their text with your own, pass a different `value`.

The example saves the notes and doesn't load them. To bring them back in the next local session, read them in a `session.start` hook, the way `hello-tabs` reads `count`.
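
A minimal sketch of that load, where `loadNotes` is a hypothetical name and `notes` is the example's own variable:

```javascript theme={null}
// The same variable the pane draws, so declare it only once in your module
let notes = []

// Hypothetical helper: copy the saved list into notes, or start empty
async function loadNotes($) {
  const saved = await $.store.get('notes')
  // get resolves to undefined when nothing is saved
  notes = Array.isArray(saved) ? saved : []
}
```

Add `await loadNotes($)` to your `session.start` hook, before `return next(e)`.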

These props make up the field's line, `Note: Type a note and press Enter ⏎ add`:

| Prop | In the example | What it is |
| :- | :- | :- |
| `label` | `Note` | The text before the field. The terminal draws `: ` after it. |
| `placeholder` | `Type a note and press Enter` | Dim text that shows while the field is empty |
| `value` | `''` | The text the field starts with. It's empty here, so the placeholder shows. |
| `submitLabel` | `add` | The word after `⏎` that says what Enter does |

Submitting an `Input` doesn't start a turn unless your callback calls [`$.prompt.submit`](/docs/en/plugins/mods/api#start-a-turn-from-a-background-job).

## Redraw a site

A drawing is a snapshot: it shows what your `ui.render` hook returned the last time the hook ran. To show something new, the hook has to run again. Claude Code runs it again for some changes, and your mod asks for the rest.

### When Claude Code redraws without being asked

Claude Code runs your `ui.render` hook again when the site's props change or the terminal's width changes. When a `Client` in the site fails and your mod handles [`ui.fault`](#when-a-client-fails), Claude Code runs the `ui.render` hook once more after your `ui.fault` hooks return, so the hook can omit the `Client`. Claude Code doesn't run the hook on a timer, and it can't tell when a variable in your module changes.
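
To omit a failed `Client`, you can set a flag in the `ui.fault` hook and check it while drawing. This sketch assumes the mod draws one `Client` and that a `ui.fault` hook takes the same `($, e, next)` arguments as the other hooks on this page. The names `onFault` and `clientOrText` are hypothetical:

```javascript theme={null}
// One flag, because this sketch assumes the mod draws a single Client
let clientFailed = false

// Hypothetical hook function, assumed to take the usual ($, e, next) arguments
async function onFault($, e, next) {
  clientFailed = true
  return next(e)
}

// Hypothetical helper: draw the Client, or a line of text once it has failed
function clientOrText({ Client, Text }, clientProps) {
  if (clientFailed) return Text({ children: ['The animation is unavailable.'] })
  return Client(clientProps)
}
```

Register the hook with `on('ui.fault', onFault)`, and draw `clientOrText($.ui.resolve(e), clientProps)` with the props your `Client` already takes. The hook doesn't call `$.ui.invalidate`, because Claude Code redraws the site after it returns.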

### Redraw when your data changes

To have your sites drawn again after your own data changes, call `$.ui.invalidate('ui.render')`. This pane counts presses. The button's callback changes `count`, then asks for a redraw:

```javascript theme={null}
let count = 0

on('ui.render', { component: 'Pane' }, async ($, e, next) => {
  if (e.requestId !== 'counter') return next(e)
  const { Box, Text, Button } = $.ui.resolve(e)
  return Box({
    flexDirection: 'row',
    columnGap: 2,
    children: [
      Button({
        key: 'more',
        label: 'Add one',
        onPress: () => {
          count += 1
          // The data changed, so ask Claude Code to draw the pane again
          $.ui.invalidate('ui.render')
        },
      }),
      Text({ children: ['Count: ' + count] }),
    ],
  })
})
```

Each press raises the number in the pane. The [`hello-tabs` example](#build-a-pane-with-tabs) wraps the same call in its `redraw` function.

A value you keep in [`$.state`](#keep-a-value-in-\$-state) doesn't need the call, because writing the value redraws the sites that read it.

### Redraw on a timer

To keep a clock, a countdown, or a value from outside the session current, redraw on a schedule. Start a timer in the module's `session.start` hook. If the module already has that hook, as `hello-tabs` does, add the [`$.clock.every`](/docs/en/plugins/mods/api#run-work-in-the-background) line to it:

```javascript theme={null}
on('session.start', async ($, e, next) => {
  // Every 1000 milliseconds, ask Claude Code to draw your sites again
  $.clock.every(1000, () => $.ui.invalidate('ui.render'))
  return next(e)
})
```

Claude Code now runs your `ui.render` hook once a second. The timer stops after the module reloads, and the new instance of the module starts its own.
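
For a countdown, one option is to work out the time left each time the hook runs instead of subtracting one on each tick, so a late redraw still shows the right value. In this sketch, `countdownText` is a hypothetical name and `deadline` is assumed to be a timestamp in milliseconds:

```javascript theme={null}
// Hypothetical helper: the time left until deadline, as minutes:seconds
// Assumes deadline and now are timestamps in milliseconds
function countdownText(deadline, now = Date.now()) {
  // Round up, and stop at zero once the deadline has passed
  const seconds = Math.max(0, Math.ceil((deadline - now) / 1000))
  const minutes = Math.floor(seconds / 60)
  return minutes + ':' + String(seconds % 60).padStart(2, '0')
}
```

Draw it with `Text({ children: [countdownText(deadline)] })`. With 90 seconds left, the text reads `1:30`.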

### How often a site can redraw

Claude Code throttles redraws of a site, so your mod can call `$.ui.invalidate` as often as its data changes. For how often each site can redraw, see the [limits table](/docs/en/plugins/mods/reference#limits).

Calls that come faster than the limit are coalesced into one redraw. That redraw runs your hook once, and the hook reads your data as it is at that moment, so the latest value shows and the values in between don't. An animation can't run faster than the limit.
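
If the values in between matter, you can collect them so one redraw shows all of them. In this minimal sketch, the names `record` and `samplesText` and the cap of 20 values are hypothetical:

```javascript theme={null}
// Hypothetical cap on how many values to keep
const MAX_SAMPLES = 20
let samples = []

// Hypothetical helper: keep each value as it arrives, then ask for a redraw
function record($, value) {
  samples = [...samples, value].slice(-MAX_SAMPLES)
  $.ui.invalidate('ui.render')
}

// Hypothetical helper: the text a ui.render hook draws from the kept values
function samplesText() {
  return samples.join(' ')
}
```

If `record` runs three times before the next redraw, that redraw still shows all three values.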

## Keep state

Where a mod keeps a value decides how long it lasts: until the module reloads, until the session ends, or from one session to the next. Use this table to pick a place for each value:

| Keep it in | It lasts until | Use it for |
| :- | :- | :- |
| A module-level variable | The module reloads, such as when you edit the module during development | Values you can lose, such as the `tab` variable in the `hello-tabs` mod |
| `$.state` | The session ends, or the user runs `/clear`, `/resume`, or `/branch` | Values a drawing depends on that should survive a reload |
| `$.store` | Your mod deletes it, or no session reads or writes the store for [`cleanupPeriodDays`](/docs/en/settings-reference#cleanupperioddays). In an Anthropic-hosted cloud session, [values can be missing sooner](#store-in-cloud-sessions). | Settings, history, anything the user expects to find next time |

`$.store` is a key-value store, saved as a JSON file of your plugin's own under `~/.claude/plugins/store/`. `$.store.get(key)` resolves to the value or `undefined`, and `$.store.set(key, value)` takes any JSON value.

### Handle missing `$.store` values in cloud sessions

In an Anthropic-hosted [cloud environment](/docs/en/cloud-environments), Claude Code saves `$.store` on the session's VM, so `$.store.get` resolves to `undefined` for a key your mod saved only on another machine or VM. Give each value a default, as in `(await $.store.get('count')) ?? 0`, to cover cases such as these:

* **A user starts a new cloud session**: it begins without the values that earlier local or cloud sessions saved
* **A user reopens a session after its VM was [reclaimed](/docs/en/claude-code-on-the-web#environment-expired)**: it runs on a fresh VM, without the values it saved itself
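
For a value that's an object, you can merge what's saved over your defaults, which covers both a missing key and a missing field. The `settings` key, its fields, and `loadSettings` in this sketch are hypothetical:

```javascript theme={null}
// Hypothetical settings and their defaults
const DEFAULT_SETTINGS = { size: 'sm', showHints: true }

// Hypothetical helper: saved fields win, and missing fields keep their defaults
async function loadSettings($) {
  const saved = await $.store.get('settings')
  // Spreading undefined adds nothing, so a fresh VM gets the defaults
  return { ...DEFAULT_SETTINGS, ...saved }
}
```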

### Keep a value in `$.state`

`$.state` holds values for the length of a session, and it redraws for you. It's reactive state: a `ui.render` hook that reads a value subscribes to it, so Claude Code redraws that site each time you write the value, and you don't call `$.ui.invalidate`. A value in `$.state` also survives a reload of the module, which a variable doesn't.

To set it up, declare your values, point your manifest at the declaration, then define and use each value. The examples move the `count` from `hello-tabs` into `$.state`.

#### Declare the values

Declare the values in a type declaration file. The outer key is your plugin's name, and each entry under it is a value and its type. Save this as `hello-tabs/types/index.d.ts`:

```typescript hello-tabs/types/index.d.ts theme={null}
declare module 'claude-code' {
  interface PluginState {
    'hello-tabs': {
      tab: 'one' | 'two'
      count: number
    }
  }
}
```

#### Point the manifest at the declaration

To let `claude plugin validate` check your code against that file, add a `types` field to the manifest with its path:

```json hello-tabs/.claude-plugin/plugin.json theme={null}
{
  "name": "hello-tabs",
  "version": "0.1.0",
  "description": "Opens a pane with two tabs and a counter",
  "author": { "name": "Your Name" },
  "types": "./types/index.d.ts"
}
```

#### Define, read, and write a value

In your module, define each value with a default, read it while drawing, and write it from a callback. `atom` names a value and its default, `read` returns it, and `update` writes it. The three helpers call `$.state.get` and `$.state.set` for you:

```javascript theme={null}
import { atom, read, update } from 'claude-code'

// At the top of the module: name the value and give its default
const count = atom({ plugin: 'hello-tabs', key: 'count' }, 0)

// In the ui.render hook: read the value to draw it
const n = await read($, count)

// In a Button: write a new value from the old one
onPress: () => update($, count, (value) => value + 1)
```

Because the `ui.render` hook read `count`, Claude Code runs the hook again each time the button writes it.

These rules apply to the code:

* **Write `plugin` and `key` as string literals**: `claude plugin validate` reads them from your source
* **Hold the result of each `atom` call in a `const`**: if you declare `count` with `let`, validation fails with `takes a source the scan can read`
* **Declare every value in the type declaration file**: otherwise validation fails with `hello-tabs.count is not declared`
* **Write from a callback or another event's hook**: a `ui.render` hook can read state and can't write it, so write from `onPress`, `onSubmit`, or a hook for another event

#### Change `hello-tabs` to use `$.state`

To move `count` in `hello-tabs` into `$.state`, change every line that uses it:

* **At the top of the module**: add the `import` line, and replace `let count = 0` with the `atom` line
* **In the `ui.render` hook**: add the `read` line before `tabButton`, and draw `'Count: ' + n` in the `Text`
* **In the Add one button**: replace `onPress` with the one in [Save from more than one session](#save-from-more-than-one-session), which saves the count as well as writing it
* **In the `session.start` hook**: replace the two lines that read `saved` with the `loadCount` call from [Load a saved value again after `/clear`](#load-a-saved-value-again-after-clear)

Keep `redraw` for the tab buttons, because `tab` is still a variable.

### Load a saved value again after `/clear`

If your mod copies a `$.store` value into `$.state` at the `session.start` event, copy the value again in a [`classic.SessionStart`](/docs/en/plugins/mods/events#hook-the-settings-hook-events) hook. The `/clear`, `/resume`, and `/branch` commands reset the `$.state` value to its default and fire the `classic.SessionStart` event. If you skip the hook, your drawing shows the default, and a callback that saves the `$.state` value overwrites what you stored.

This code loads `count` from both hooks. It builds on the `$.state` version of `hello-tabs`, where `count` is an atom and `update` is imported. Put `loadCount` above `register`, and add the `loadCount` call to the `session.start` hook you already have. `classic.SessionStart` also fires at startup and after compaction. The `session.start` hook already covers startup, and compaction doesn't reset `$.state`, so the filter on `source` keeps the hook to the three resets:

```javascript theme={null}
// Copy the saved count from $.store into $.state, or 0 if nothing is saved
async function loadCount($) {
  const saved = Number((await $.store.get('count')) ?? 0)
  await update($, count, () => saved)
}

// Runs before your first prompt, and again after a reload
on('session.start', async ($, e, next) => {
  await loadCount($)
  return next(e)
})

// Runs again after /clear, /resume, and /branch, which reports its source as 'fork'
on('classic.SessionStart', { source: ['clear', 'resume', 'fork'] }, async ($, e, next) => {
  await loadCount($)
  return next(e)
})
```

With both hooks in place, the pane shows the saved count instead of `0` after `/clear`, and the next press of **Add one** adds to the saved count.

`loadCount` writes the stored value over the one in `$.state`, and `session.start` fires again each time the module reloads. To keep the store from falling behind, save on every change, as the **Add one** button does.

To check that the saved value loads again without starting a session, [test the drawing after `/clear`](/docs/en/plugins/mods/test#test-a-drawing-after-clear).

### Save from more than one session

Local sessions on your machine that run your mod share one `$.store`. A `get` followed by a `set` isn't atomic. When two sessions each read a value, change it, and write it back, they race, and the second write replaces the first.

To make a lost write less likely, do the following:

* **Give each item its own key**: a `set` changes only its own key, so sessions that write different keys don't overwrite each other
* **Read again right before you write**: for a value that several sessions change, `get` the key in the callback and build the new value from that, not from a copy you loaded at `session.start`. Another session's write is still lost if it lands between your `get` and your `set`.

This button adds one to whatever the store holds now, then updates the drawing:

```javascript theme={null}
onPress: async () => {
  // Read what the store holds now, which another session may have changed
  const saved = Number((await $.store.get('count')) ?? 0)
  // Save the new count, then show it
  await $.store.set('count', saved + 1)
  await update($, count, () => saved + 1)
}
```

If a second session has pressed its own button three times since this session started, this press shows and saves a count that includes those three.
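
Giving each item its own key could look like this sketch, which keeps one count for each name. The `count-` prefix and the names `bump` and `total` are hypothetical, and it assumes your mod already knows which names to read:

```javascript theme={null}
// Hypothetical helper: add one to a single item's count, under its own key
async function bump($, name) {
  const key = 'count-' + name
  const updated = Number((await $.store.get(key)) ?? 0) + 1
  await $.store.set(key, updated)
  return updated
}

// Hypothetical helper: add up the counts, assuming the caller knows the names
async function total($, names) {
  const values = await Promise.all(names.map((name) => $.store.get('count-' + name)))
  return values.reduce((sum, value) => sum + Number(value ?? 0), 0)
}
```

Two sessions that bump different names keep both writes. Two sessions that bump the same name can still race.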

## Next steps

* [React to events](/docs/en/plugins/mods/events): feed your drawing from tool calls and turns
* [Use the mods API](/docs/en/plugins/mods/api): feed your drawing from timers and model calls
* [Test a drawing](/docs/en/plugins/mods/test#test-a-drawing): press your buttons from a test, on more than one surface
* [Mods reference](/docs/en/plugins/mods/reference): where to look up a prop, which app draws each site, and the limits