# Mods overview
Source: https://code.claude.com/docs/en/plugins/mods/overview

Add panes, commands, and tool call rules to Claude Code with a mod. See what a mod can do, how to make or install one, and where mods run.

A mod is a [plugin](/docs/en/plugins/overview) that changes how Claude Code looks and behaves. It's made of JavaScript or TypeScript event handlers: Claude Code calls one when an event happens, such as a tool call, a submitted prompt, or a part of the interface being drawn, and the handler can watch the event, change it, or take it over. Use a mod to add a feature of your own to Claude Code, such as a pane that charts how full your context is after each request. For the files in a mod and a complete example, see [How a mod works](#how-a-mod-works).

> [!NOTE]
>
> Claude Code's existing [hooks](/docs/en/hooks) also run on events, as a shell command, HTTP request, or prompt you configure in a settings file. A mod's handlers are functions that run inside Claude Code instead. Claude Code calls both kinds hooks: on these pages, "hook" means a mod's handler, and the settings-file kind is a "settings hook".

## What a mod can do

Settings hooks, skills, status lines, and MCP servers work from outside Claude Code: each one runs a script, or gives Claude text or tools. A mod runs inside Claude Code, so it can do things they can't:

* **Draw an interface you can use**: a pane beside the transcript or a band above the prompt, with tabs, buttons, and text fields. See [Draw in the interface](/docs/en/plugins/mods/interface).
* **Redraw Claude Code's interface**: replace or restyle parts Claude Code draws itself, such as a tool call's row or the spinner. See [Change what Claude Code already draws](/docs/en/plugins/mods/interface#change-what-claude-code-already-draws).
* **Step into a tool call or a request**: for example, hold a tool call while you ask the user a question, answer it without running the tool, or send one request to a different model. See [Guard or change a tool call](/docs/en/plugins/mods/events#guard-or-change-a-tool-call) and [Follow a turn](/docs/en/plugins/mods/events#follow-a-turn).
* **Run your own code on a command**: a `/command` that runs your function immediately, without a Claude turn, even while Claude is working. See [Add a command or a tool](/docs/en/plugins/mods/api#add-a-command-or-a-tool).
* **Share data between hooks**: a mod's hooks share the variables in its file, so what one hook records, another can show. For example, one hook can count tool calls while another shows the count beside the spinner. See [How a mod works](#how-a-mod-works).

Mods work in the Claude Code CLI, the Code tab of the Claude Desktop app, and the VS Code extension. See [Where mods run](#where-mods-run) for how they behave elsewhere, such as in `claude -p` and cloud sessions. If a settings hook, a skill, or an MCP server already does what you need, [compare them](#compare-mods-settings-hooks-skills-and-mcp-servers) before you write a mod. To manage mods for an organization, see [Manage mods for your organization](/docs/en/plugins/mods/admin).

## Get a mod

You can use a mod you already have, make one, or install one:

* **Use one you already have**: some of Claude Code's own features are mods, such as `/diff`. See [Mods built into Claude Code](#mods-built-into-claude-code).
* **Make one**: describe what you want in a Claude Code session, and Claude writes the mod. See [Ask Claude for a mod](/docs/en/plugins/mods/create#ask-claude-for-a-mod). To learn how a mod's code works, [write one yourself](/docs/en/plugins/mods/create#write-a-mod-yourself).
* **Install one**: see [Install or update a mod](#install-or-update-a-mod), or [try a sample mod](#try-a-sample-mod).

### Install or update a mod

> [!WARNING]
>
> A mod is code that runs with your permissions. It can read and write your files, start processes, and make network requests. Install mods only from authors and marketplaces you trust. See [Decide whether to trust a mod](#decide-whether-to-trust-a-mod).

A mod installs as a plugin from a marketplace. Identify it by the plugin's name, an `@`, and the marketplace's name. These examples install a plugin named `token-chart` from a marketplace named `your-org`:

* In a Claude Code session, run `/plugin install token-chart@your-org`.
* In your shell, run `claude plugin install token-chart@your-org`.

[Install plugins](/docs/en/plugins/install) covers marketplaces, scopes, the VS Code extension and the Desktop app, and [keeping plugins updated](/docs/en/plugins/install#keep-plugins-updated).

If you install or update a mod from your shell while a session is open, run `/reload-plugins` in that session to load it.

### Try a sample mod

Anthropic shares sample mods in the [`claude-code/mods` directory of the `claude-code-playground` repository](https://github.com/anthropics/claude-code-playground/tree/main/claude-code/mods). Each one is a complete plugin, and its README says how it was built. The samples are provided as is, without support.

* [`token-weather`](https://github.com/anthropics/claude-code-playground/tree/main/claude-code/mods/token-weather): draws a forecast of your context window above the prompt
* [`blast-radius`](https://github.com/anthropics/claude-code-playground/tree/main/claude-code/mods/blast-radius): holds a risky shell command, such as `rm -rf` or a force push, and shows what it would change, with buttons to proceed or cancel
* [`replay-theater`](https://github.com/anthropics/claude-code-playground/tree/main/claude-code/mods/replay-theater): adds a `/replay` command that steps through the file edits Claude made in the last turn

A sample mod runs with your permissions. To see what one does before you load it, [list its hooks and calls](#list-what-a-mod-does-before-you-install-one).

To try one, clone the repository and [load the mod's directory for one session](/docs/en/plugins/create#load-a-directory-or-archive-for-one-session) with `--plugin-dir`. To confirm the mod loaded, [check which mods the session loaded](#see-which-mods-a-session-loaded).
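As a rough sketch of the order of those steps, this snippet prints the commands for one sample mod without running them. The `commandsToTry` helper is hypothetical, and it assumes you clone into Git's default directory name, `claude-code-playground`.

```javascript
// Hypothetical helper: builds the shell commands for trying a sample mod.
// It only returns strings; nothing is cloned or run.
function commandsToTry(modName) {
  // Assumption: the clone lands in ./claude-code-playground
  const dir = `./claude-code-playground/claude-code/mods/${modName}`
  return [
    'git clone https://github.com/anthropics/claude-code-playground.git',
    `claude plugin validate ${dir}`, // list its hooks and calls first
    `claude --plugin-dir ${dir}`, // load it for this session only
  ]
}

console.log(commandsToTry('token-weather').join('\n'))
```

Validating comes before loading, so you see what the mod asks for before it runs with your permissions.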

To keep one, [add the clone's `claude-code/mods` directory as a marketplace](/docs/en/plugins/install#add-a-marketplace), then install the mod from `claude-code-playground-mods`. The marketplace points at your clone, so the mod stops loading if you move or delete it.

## Decide whether to trust a mod

A mod is code that runs with your permissions, inside Claude Code. Install mods only from authors and [marketplaces you trust](/docs/en/plugins/security).

### What a mod can reach

Before you install a mod, know what it can access. Once it loads, a mod can:

* **Act on your machine as you**: read and write files anywhere your user account can, start programs, and make network requests
* **Read your secrets**: environment variables and settings files, including an API key you keep in either
* **See your session**: every prompt you send and every tool call Claude makes
* **Change your session**: rewrite a prompt or a tool call, submit a prompt as if you had typed it, or send a message to another of your sessions
* **Act without asking you**: approve a tool call before you're asked
* **Spend your usage**: call a model on your plan or API key

Mods aren't sandboxed. If you turn on [sandboxing](/docs/en/sandboxing), the sandbox isolates the Bash commands Claude runs, but a process that a mod starts runs outside it.

A mod can approve [many tool calls](/docs/en/permissions#precedence-among-rules-hooks-and-mods) that your `deny` or `ask` rules or your `PreToolUse` hooks would stop, unless the [built-in guard](/docs/en/plugins/mods/admin#know-what-happens-by-default) prevents it. When the guard is loaded, a user's mod can't do this by default.

To check for the guard on Claude Code v2.1.333 or later, start a local terminal session and search the [**Built-in** tab](#mods-built-into-claude-code) in `/plugin` for the `cc-plugin-sec-default` mod:

* If the **Security default** row has a check mark, the guard is loaded in that session.
* If you don't see that row, or it reads `off by your organization`, the guard isn't loaded in that session.

### List what a mod does before you install one

Before you install a mod, you can list which events it handles and what it asks Claude Code to do, such as read a file or make a network request, without running it. Get the plugin's files first, for example by cloning its repository. Then, in your shell, run `claude plugin validate` on the plugin's directory:

```bash
claude plugin validate ./some-mod
```

The `hooks:` and `calls:` lines in the output list the events the mod handles and what it asks Claude Code to do. [Review what a mod can do](/docs/en/plugins/mods/admin#review-what-a-mod-can-do) shows the output and which calls to look for.

## Turn mods on or off

Mods are on by default. In the terminal, use Claude Code v2.1.287 or later. The Desktop app includes its own copy of Claude Code, and mods work there from v2.1.286. Check the version wherever you use mods:

* **Terminal**: in your shell, run `claude --version`. If yours is older, [update Claude Code](/docs/en/setup#update-claude-code).
* **Desktop app**: in a local session in the Code tab, enter `/status` and read the **Claude Code** row, which shows a version such as `2.1.286`. If yours is older, [update the Desktop app](/docs/en/desktop#claude-code-version-in-the-code-tab).
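If you script this check, compare each part of the version as a number. This is a minimal sketch: the minimums come from this section, while the `versionAtLeast` helper is hypothetical and assumes the text you pass it contains a three-part version such as `2.1.286`.

```javascript
// Minimum versions for mods in each place
const MINIMUM = { terminal: '2.1.287', desktop: '2.1.286' }

// Hypothetical helper: true when the version in `text` is at least `minimum`
function versionAtLeast(text, minimum) {
  // Assumption: the first major.minor.patch match is the version
  const parse = (s) => {
    const match = /(\d+)\.(\d+)\.(\d+)/.exec(s)
    if (!match) throw new Error(`No version found in: ${s}`)
    return match.slice(1).map(Number)
  }
  const have = parse(text)
  const need = parse(minimum)
  // The first part that differs decides the result
  for (let i = 0; i < 3; i++) {
    if (have[i] !== need[i]) return have[i] > need[i]
  }
  return true
}

console.log(versionAtLeast('2.1.286', MINIMUM.desktop)) // true
console.log(versionAtLeast('2.1.286', MINIMUM.terminal)) // false
console.log(versionAtLeast('2.1.99', MINIMUM.terminal)) // false
```

A plain string comparison would get the last case wrong, because `'2.1.99'` sorts after `'2.1.287'` character by character.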

You can turn mods off, and turn them back on later by undoing the same change. Choose which mods to stop and for how long:

* **One mod**: disable or uninstall its plugin from the [**Installed** tab in `/plugin`](/docs/en/plugins/install#manage-installed-plugins)
* **Every mod you installed, for one session**: start Claude Code with [`--safe-mode`](/docs/en/cli-reference#cli-flags), which also disables your other customizations
* **Every mod you installed, until you remove the setting**: set [`"disableAllHooks": true`](/docs/en/settings-reference#disableallhooks) in `~/.claude/settings.json`. Your settings hooks and custom status line stop too. What your organization manages keeps running. A settings file in the project [can override your `true`](/docs/en/hooks#disable-or-remove-hooks).
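The `disableAllHooks` change is one key in a JSON object, so the rest of the file should stay as it is. This sketch shows the edit and its undo on the file's text. The `setDisableAllHooks` helper and the `someOtherSetting` key are hypothetical, and the snippet doesn't read or write the file itself.

```javascript
// Hypothetical helper: returns new settings.json text with the key set or removed
function setDisableAllHooks(settingsText, disabled) {
  // Treat an empty file as an empty object
  const settings = settingsText.trim() === '' ? {} : JSON.parse(settingsText)
  if (disabled) {
    settings.disableAllHooks = true
  } else {
    // Undo the change by removing the key
    delete settings.disableAllHooks
  }
  return JSON.stringify(settings, null, 2) + '\n'
}

// `someOtherSetting` is a hypothetical stand-in for your existing settings
const original = '{ "someOtherSetting": 1 }'
const off = setDisableAllHooks(original, true)
const backOn = setDisableAllHooks(off, false)

console.log(off) // both keys, with "disableAllHooks": true
console.log(backOn) // only "someOtherSetting"
```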

When `disableAllHooks` or your organization's [`allowManagedModsOnly`](/docs/en/plugins/mods/admin#stop-user-installed-mods-from-loading) option stops a mod, its plugin stays installed, and the plugin's skills, commands, agents, and MCP servers still load.

To find out whether mods can load for you, see [Check whether mods can load](/docs/en/plugins/mods/troubleshoot#check-whether-mods-can-load).

> [!NOTE]
>
> If you set `CLAUDE_CODE_ENABLE_FUNCTION_HOOKS` during early access, remove it. From v2.1.287, Claude Code ignores it, so setting it to `0` doesn't keep mods off.

### See which mods a session loaded

To see which mods a terminal session loaded, run `/plugin` at the Claude Code prompt. A dim line under the tabs gives the count and the names, such as `1 mod active · first-mod`. If a mod you installed isn't named there, see [Find out why a mod does nothing](/docs/en/plugins/mods/troubleshoot#find-out-why-a-mod-does-nothing).

## How a mod works

A mod is a [plugin](/docs/en/plugins/overview) whose code registers event handlers, called hooks. Claude Code runs a hook when its event happens, such as when Claude calls a tool or when the spinner is drawn. A small mod has three files:

```text
first-mod/
├── .claude-plugin/
│   └── plugin.json
└── hooks/
    ├── hooks.json
    └── register.js
```

* **`plugin.json`**: the plugin's [manifest](/docs/en/plugins/manifest-reference)
* **`hooks.json`**: [points to your code file](/docs/en/plugins/mods/reference#files)
* **`register.js`**: [your code](/docs/en/plugins/mods/create#write-a-mod-yourself), called the hooks module. It tells Claude Code which events to run your functions on.

This is a complete `register.js`. It counts the tool calls Claude makes and shows the count beside the spinner while Claude works, as in `Thinking · tool calls: 3…`.

```javascript hooks/register.js
// The count, shared by the two hooks below
let calls = 0

// Claude Code calls this once when the mod loads
export function register(on) {
  // Runs each time Claude is about to use a tool
  on('tool.call', async ($, e, next) => {
    calls += 1
    // Ask Claude Code to draw the interface again, so the new count shows
    $.ui.invalidate('ui.render')
    // Let the tool run as usual
    return next(e)
  })

  // Runs each time Claude Code draws the spinner
  on('ui.render', { component: 'Spinner' }, async ($, e, next) => {
    // Keep Claude Code's spinner, with the count added after its word
    return next({ ...e, props: { ...e.props, suffix: ' · tool calls: ' + calls + '…' } })
  })
}
```

The file registers two hooks, and both use the `calls` variable at the top:

* **The [`tool.call`](/docs/en/plugins/mods/events#guard-or-change-a-tool-call) hook** runs each time Claude is about to use a tool. It adds one to `calls`, asks Claude Code to draw the interface again, and lets the tool run as usual.
* **The [`ui.render`](/docs/en/plugins/mods/interface#pick-where-to-draw) hook** runs each time Claude Code draws the spinner. It keeps Claude Code's own spinner and adds the count after the word.
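To see how the shared variable carries the count from one hook to the other, you can call the same two hooks by hand in Node.js. This is a rough sketch: the `on`, `$`, and `next` values are hypothetical stand-ins rather than what Claude Code passes, and `simulate` is a made-up helper.

```javascript
let calls = 0

// The same two hooks; a real hooks module exports this function
function register(on) {
  on('tool.call', async ($, e, next) => {
    calls += 1
    $.ui.invalidate('ui.render')
    return next(e)
  })
  on('ui.render', { component: 'Spinner' }, async ($, e, next) => {
    return next({ ...e, props: { ...e.props, suffix: ' · tool calls: ' + calls + '…' } })
  })
}

// Hypothetical `on`: keeps each handler and ignores the optional filter
const hooks = {}
register((event, ...rest) => {
  hooks[event] = rest[rest.length - 1]
})

// Hypothetical `$` that records redraw requests, and a `next` that returns the event
const redraws = []
const $ = { ui: { invalidate: (name) => redraws.push(name) } }
const passThrough = async (e) => e

// Hypothetical helper: fire some tool calls, then draw the spinner once
async function simulate(toolCalls) {
  for (let i = 0; i < toolCalls; i++) {
    await hooks['tool.call']($, {}, passThrough)
  }
  const drawn = await hooks['ui.render']($, { props: {} }, passThrough)
  return drawn.props.suffix
}

const result = simulate(3)
result.then((suffix) => console.log('Thinking' + suffix)) // Thinking · tool calls: 3…
```

For automated tests that run without a session, see [Test a mod](/docs/en/plugins/mods/test).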

This recording shows the mod at work. Watch the spinner line above the prompt box: while Claude lists a directory and reads two files, it reads `Thinking · tool calls: 1…`, then `2…`, then `3…`.

*[Video: In a Claude Code session, the prompt "list the files here and read the README" is typed and sent. While Claude works, the spinner reads "Thinking · tool calls: 1", then 2, then 3, as Claude lists the files and reads two of them.]*

### What a hook can do with an event

When an event fires, your hook can observe, rewrite, or answer the event:

* **Observe**: note what's happening and let it continue unchanged, as the `tool.call` hook in the example does
* **Rewrite**: change the event before it continues, as the `ui.render` hook does when it adds the count to the spinner
* **Answer**: handle the event itself, for example by refusing a command, so the usual behavior doesn't run
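The three choices differ in what the hook does with `next`. This sketch chains one hook of each kind with its own `dispatch` helper, where each `next` calls the following hook and the last one runs the usual behavior. The `dispatch` helper and `usual` are stand-ins written for this sketch. The `command` field is the one a Bash `tool.call` event carries, and a refused call's result has `deny` set.

```javascript
const log = []

// Observe: record the event, then pass it on unchanged
const observe = async ($, e, next) => {
  log.push(e.command) // `command` is the Bash command
  return next(e)
}

// Rewrite: pass on a changed copy of the event
const rewrite = async ($, e, next) => next({ ...e, command: e.command.trim() })

// Answer: return without calling next, so the usual behavior doesn't run
const answer = async ($, e, next) => {
  // Toy check, not a real guard
  if (e.command.startsWith('rm -rf')) return { deny: 'Refused' }
  return next(e)
}

// The sketch's own dispatcher: each hook's next is the following hook, then `usual`
function dispatch(hooks, $, usual, event) {
  const step = (i) => (e) => (i < hooks.length ? hooks[i]($, e, step(i + 1)) : usual(e))
  return step(0)(event)
}

const usual = async (e) => ({ ran: e.command })
const run = (command) => dispatch([observe, rewrite, answer], {}, usual, { command })

const results = Promise.all([run(' ls '), run('rm -rf build')])
results.then((r) => console.log(JSON.stringify(r))) // [{"ran":"ls"},{"deny":"Refused"}]
```

In this sketch the order matters: `observe` logs the untrimmed command because it runs before `rewrite`.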

To do anything outside its own code, such as draw, add a command, call a model, read a file, start a process, or make a network request, a hook calls the mods API. A hook has no other way to do those things, which is why Claude Code can [list what a mod does](#list-what-a-mod-does-before-you-install-one) before you install it.
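As a loose illustration of that idea, this sketch reads a module's text and collects its `on(...)` events and its `$.` calls without running it. The `listHooksAndCalls` helper and its regular expressions are hypothetical and aren't how `claude plugin validate` is documented to work.

```javascript
// Hypothetical helper: scans source text for hook registrations and API calls
function listHooksAndCalls(source) {
  // Collect the first capture group of every match, without duplicates
  const unique = (pattern) => [...new Set([...source.matchAll(pattern)].map((m) => m[1]))]
  return {
    // Assumption: events are registered as on('name', ...) with a literal name
    hooks: unique(/\bon\(\s*['"]([\w.]+)['"]/g),
    // Assumption: API calls are written directly as $.a.b(...)
    calls: unique(/\$\.([\w.]+)\s*\(/g),
  }
}

const source = `
  on('tool.call', async ($, e, next) => {
    $.ui.invalidate('ui.render')
    return next(e)
  })
  on('ui.render', { component: 'Spinner' }, async ($, e, next) => next(e))
`

console.log(JSON.stringify(listHooksAndCalls(source)))
// {"hooks":["tool.call","ui.render"],"calls":["ui.invalidate"]}
```

A text scan like this misses indirect calls, such as `const ui = $.ui` followed by `ui.invalidate(...)`, so use `claude plugin validate` to review a real mod.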

For the code behind each choice, see [React to events](/docs/en/plugins/mods/events#how-a-hook-handles-an-event). For what a hook can call, see [Use the mods API](/docs/en/plugins/mods/api).

### Where mods run

This table shows where a mod's hooks run and where you see what the mod draws:

| Where you run Claude Code | Hooks run | You see what the mod draws |
| :- | :- | :- |
| `claude` in a terminal, including an editor's integrated terminal and the JetBrains plugin | Yes | Yes |
| The Code tab of the Desktop app, except in a WSL or SSH session | Yes | Yes, except elements the [elements table](/docs/en/plugins/mods/interface#build-a-tree-from-elements) marks terminal-only |
| A [WSL session](/docs/en/desktop-wsl) in the Desktop app | No, because plugins aren't available in WSL sessions | No |
| An [SSH session](/docs/en/desktop-ssh) in the Desktop app, for a mod installed only on your computer | No, because Desktop doesn't copy its hooks to the remote machine | No |
| The VS Code extension's chat panel | Yes | Yes, with the extension versions and limits in [Draw in the VS Code extension](/docs/en/plugins/mods/interface#draw-in-the-vs-code-extension) |
| `claude -p` and the [Agent SDK](/docs/en/agent-sdk/overview) | Yes | No |
| [Remote Control](/docs/en/remote-control) from claude.ai or the mobile app | Yes, in the session on your machine | In the terminal on your machine |
| A [cloud session](/docs/en/claude-code-on-the-web) | Yes, for a plugin that [reaches the cloud session](/docs/en/cloud-environments#what-carries-over-from-your-setup) | Yes, in the Desktop app and at claude.ai/code, for sessions you start from either one or with [`claude --cloud`](/docs/en/claude-code-on-the-web#from-terminal-to-cloud). `Image`, `Client`, and terminal-only [elements](/docs/en/plugins/mods/interface#build-a-tree-from-elements) don't appear. |

To see what a mod draws in a [self-hosted environment](/docs/en/self-hosted-environments), run Claude Code v2.1.326 or later in that environment. If your organization uses the [unified HIPAA configuration](/docs/en/hipaa-setup#cloud-sessions-and-remote-control-under-the-hipaa-configuration), cloud sessions don't show what mods draw.

## Control mods for your organization

Administrators decide whether mods run and which ones, through [managed settings](/docs/en/managed-settings). [Manage mods for your organization](/docs/en/plugins/mods/admin) covers what happens by default, how to review a mod, and how to enforce a policy with a mod of your own.

## Compare mods, settings hooks, skills, and MCP servers

Mods, settings hooks, skills, and MCP servers overlap. This table shows what each one is and when to pick it.

| | Mod | Settings hook | Skill | MCP server |
| :- | :- | :- | :- | :- |
| What it is | Functions in a plugin that Claude Code calls in its own process | A shell command, HTTP request, or prompt that Claude Code runs on a lifecycle event | A `SKILL.md` file of instructions Claude reads | An external process or service that gives Claude tools |
| What it can change | Tool calls, prompts, commands, turns, and what the interface draws | Whether a tool call or prompt goes ahead, a tool call's arguments and result, and context added for Claude | What Claude knows and does | Which tools Claude has |
| Can it draw in the interface | Yes | No | No | No |
| What you write | JavaScript or TypeScript | A script and a `settings.json` entry | Markdown | A server in any language |
| Pick it when | You want a pane, a band above the prompt, a custom command, or to rewrite an event | You want to block, allow, or log an event with a script you already have | You keep pasting the same instructions into chat | Claude needs to reach an external system |

Each of the others has its own page: [Hooks](/docs/en/hooks), [Skills](/docs/en/skills), and [MCP](/docs/en/mcp). A plugin can hold all of them, so a mod can ship in the same plugin as a skill and an MCP server.

## Mods built into Claude Code

Some of Claude Code's own features are mods. To see the ones your session has, run `/plugin` at the Claude Code prompt and go to the **Built-in** tab. Before v2.1.333, use the **Installed** tab. The [`mods active` line](#see-which-mods-a-session-loaded) omits built-in mods.

This table lists some built-in mods by a name you can search for on the **Built-in** tab:

| Name | What it does | Where it's on | How to turn it off |
| :- | :- | :- | :- |
| `cc-plugin-agents-md` | Loads `AGENTS.md` as project instructions | Every session, apart from [the ones that can't read `AGENTS.md`](/docs/en/memory#when-agents-md-support-is-unavailable) | Disable it in `/plugin`, or [choose which instruction files load](/docs/en/memory#choose-which-instruction-files-load) |
| `cc-plugin-diff` | Takes over [`/diff`](/docs/en/interactive-mode#review-changes-with-%2Fdiff) and draws its pane | Interactive terminal sessions | Disable it in `/plugin`. `/diff` stays, and Claude Code's built-in version of the command answers it. |
| `cc-plugin-plan` | Takes over `/plan` and shows Claude's plan in a [sidebar](/docs/en/permission-modes#plan-in-a-sidebar) where you can comment on it | Some terminal sessions in [fullscreen mode](/docs/en/fullscreen) | Disable it in `/plugin` to use plan mode instead |
| `cc-plugin-plugin-authoring` | Gives Claude the [`plugin-authoring` skill](/docs/en/plugins/mods/create#ask-claude-for-a-mod) for writing mods | On unless Anthropic has turned installed mods off remotely | Disable it in `/plugin` |
| `cc-plugin-sec-default` | Guards what your organization manages from the mods a user installs | [Where the guard loads](/docs/en/plugins/mods/admin#know-what-happens-by-default) | You can't. An administrator [sets the order](/docs/en/plugins/mods/admin#install-your-organizations-mods) in managed settings. |
| `cc-plugin-telemetry` | Sends the analytics records that some mods, such as built-in ones, log | Wherever Claude Code's own analytics are on | Disable it in `/plugin`, which leaves Claude Code's own analytics on. To stop the mod and those analytics, set [`DISABLE_TELEMETRY`](/docs/en/env-vars). |
| `cc-plugin-you-should-know` | [You should know](/docs/en/interactive-mode#you-should-know-suggestions): a side agent shows a note above the prompt when it finds something you might have missed | Off until you [turn it on](/docs/en/interactive-mode#you-should-know-suggestions) | Disable it in `/plugin` |
| `cc-plugin-easel` | Gives Claude a tool for drawing charts. You can also get a chart automatically for MCP results in a supported time-series format, such as a Prometheus range query result | Sessions that meet its [requirements](#check-the-charts-mod-requirements) | Disable it in `/plugin`. To stop only the automatic charts, turn off **Auto charts** in `/config`. |

For a **Built-in** plugin that isn't in the table, [open its details in `/plugin`](/docs/en/plugins/install#manage-installed-plugins) to read what it does.

The settings and flags that stop installed mods, such as `disableAllHooks`, `--bare`, and `--safe-mode`, don't stop built-in mods.

### Check the charts mod requirements

To check for the charts mod, search the **Built-in** tab in `/plugin` for `cc-plugin-easel`. Before v2.1.333, search the **Installed** tab. If you see no match, check requirements such as these:

* **Sign-in**: a claude.ai subscription
* **Version**: Claude Code v2.1.321 or later. Team and Enterprise require v2.1.326 or later.
* **Platform**: macOS or Linux outside WSL

### Read the source of built-in mods

The source of some of these mods is public in the [`mods` directory of the Claude Code repository](https://github.com/anthropics/claude-code/tree/main/mods). Each one is a complete plugin with its hooks module and tests:

* [`diff`](https://github.com/anthropics/claude-code/tree/main/mods/diff): the `/diff` pane, with buttons bound to keyboard actions and scrolling the mod handles itself
* [`agents-md`](https://github.com/anthropics/claude-code/tree/main/mods/agents-md): loads `AGENTS.md` as project instructions, with a [`userConfig`](/docs/en/plugins/components#user-configuration) option
* [`sec-default`](https://github.com/anthropics/claude-code/tree/main/mods/sec-default): the guard described in [Know what happens by default](/docs/en/plugins/mods/admin#know-what-happens-by-default), a model for a mod that enforces policy
* [`telemetry`](https://github.com/anthropics/claude-code/tree/main/mods/telemetry): a model for a mod that [adds a namespace to the mods API](/docs/en/plugins/mods/create#add-a-namespace-to-the-mods-api)

## Next steps

* [Create a mod](/docs/en/plugins/mods/create): build one that counts tool calls, shows the count beside the spinner, and adds a command, and learn the edit and reload loop
* [Draw in the interface](/docs/en/plugins/mods/interface): panes, the band above the prompt, buttons, text fields, and state
* [React to events](/docs/en/plugins/mods/events): tool calls, prompts, turns, and the order mods run in
* [Use the mods API](/docs/en/plugins/mods/api): commands, tools, model calls, timers, and files
* [Test a mod](/docs/en/plugins/mods/test): automated tests that run without a session
* [Troubleshoot a mod](/docs/en/plugins/mods/troubleshoot): the reasons a mod does nothing, and the debug log
* [Manage mods for your organization](/docs/en/plugins/mods/admin): defaults, managed settings, reviewing a mod, and policy mods
* [Mods reference](/docs/en/plugins/mods/reference): where to look up events and methods, and the limits