# Mods reference
Source: https://code.claude.com/docs/en/plugins/mods/reference

Find the type declarations that list every mod event, method, and prop, and look up file layout, which app draws what, and limits.

The [type declarations on GitHub](https://github.com/anthropics/claude-code/blob/main/mods/types/claude-code.d.ts) document the events, mods API methods, and props a [mod](/docs/en/plugins/mods/overview) can use. Start with [how to search the declarations](#look-up), or go to a mod's [files](#files), [render sites by app](#render-sites), or [limits](#limits).

## Look up an event, method, or prop

To look up a name, open the [type declarations on GitHub](https://github.com/anthropics/claude-code/blob/main/mods/types/claude-code.d.ts) and search for the name in one of these forms:

* **An event**: its name in quotes, such as `'tool.call'`. The entry names the type that holds the event's fields, so search for that type next.
* **A hook's `next` argument**: `type Next<`
* **A mods API method**: its namespace, a colon, and a brace, such as `fs: {` for `$.fs.write`. The namespace's methods follow.
* **A [render site's](#render-sites) props**: the site's name and a colon, such as `AbovePrompt:`
* **An element's props**: the element's name and `Props`, such as `ButtonProps`

The comment above an entry says what the event, method, or prop does. If your browser's search misses a name on GitHub, search the [raw file](https://raw.githubusercontent.com/anthropics/claude-code/main/mods/types/claude-code.d.ts).

The GitHub copy can describe a newer or older Claude Code version than you run. For your version's declarations, search the [copy Claude Code writes](/docs/en/plugins/mods/create#get-the-types-for-your-build) into your mod's directory.

## Files

A mod is a plugin directory with these files:

| File | Required | Contents |
| :- | :- | :- |
| `.claude-plugin/plugin.json` | Yes | The plugin [manifest](/docs/en/plugins/manifest-reference). Mods add no required fields. |
| `hooks/hooks.json` | Yes | `modules`: an array with one path, relative to this file, to the hooks module, as in `"modules": ["./register.js"]`. Can also hold [settings hooks](/docs/en/hooks) under `hooks`. |
| The hooks module, such as [`hooks/register.js`](/docs/en/plugins/mods/create#write-a-mod-yourself) | Yes | The mod's entry point. Exports `register(on, options)`. Named `.js`, `.mjs`, `.cjs`, `.jsx`, `.ts`, `.mts`, `.cts`, or `.tsx`. An ES module. |
| [`types/index.d.ts`](/docs/en/plugins/mods/interface#declare-the-values), unless `types` in the manifest names another path | When the mod uses `$.state` or adds a namespace to the mods API | Declares `PluginState` values and any namespace the mod adds. Leaving `types` out of the manifest requires Claude Code v2.1.299 or later. |
| Files whose names end in `.test.ts` or `.test.tsx` | No | Tests that [`claude plugin test`](/docs/en/plugins/mods/test#write-a-test) runs |

`register` receives `on` and `options`. `options` holds the values of the [`userConfig`](/docs/en/plugins/components#user-configuration) fields the manifest declares, with defaults filled in.
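
A minimal sketch of a `register` function that reads one option before it adds a hook. The `allowResume` field is a hypothetical `userConfig` entry, and the `($, e, next)` argument order is an assumption, so check it against the types for your build. The `e.resume` field and the `{ deny }` result come from [Resumed subagent runs](#resumed-subagent-runs).

```javascript
// In the hooks module, declare this as `export function register(on, options)`.
function register(on, options) {
  // Hypothetical userConfig field. Its default is already filled in here.
  if (options.allowResume) return;

  // Assumed hook argument order: ($, e, next).
  on('agent.spawn', ($, e, next) => {
    // Refuse resumed runs and pass every other start through unchanged.
    if (e.resume) return { deny: 'resumed subagent runs are turned off' };
    return next(e);
  });
}
```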

## Telemetry

`telemetry.log` fires when a telemetry record is about to be logged. In your mod, give a telemetry hook the filter `{ to: 'collector' }`, as in `on('telemetry.log', { to: 'collector' }, hook)`. Without the filter, the mod fails `claude plugin validate`.
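
As a sketch, this hook carries the required filter and counts the records it sees. It assumes the `($, e, next)` argument order and that calling `next(e)` lets the record continue unchanged. The `seen` counter is only for illustration.

```javascript
// Illustrative counter, not part of the mods API.
let seen = 0;

// In the hooks module, declare this as `export function register(on)`.
function register(on) {
  // The { to: 'collector' } filter is what `claude plugin validate` requires.
  // Assumed hook argument order: ($, e, next).
  on('telemetry.log', { to: 'collector' }, ($, e, next) => {
    seen += 1;
    // Assumed: next(e) passes the record on without changes.
    return next(e);
  });
}
```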

> [!NOTE]
>
> To run your hook in sessions that load the [built-in guard](/docs/en/plugins/mods/admin#know-what-happens-by-default), such as on a Team or Enterprise login, ask the organization's administrator to [install your mod as theirs](/docs/en/plugins/mods/admin#install-your-organizations-mods). If you or another user installs it instead, the hook [doesn't run in those sessions](/docs/en/plugins/mods/admin#hooks-the-guard-passes-over) on Claude Code v2.1.328 or later.

## Send a changed system prompt section or tool description with `breakPromptCache`

To change a system prompt section or a tool description in a running conversation, call `$.ui.invalidate('prompt.section')` or `$.ui.invalidate('tool.describe')` so your hook runs again. Then return `{ text, breakPromptCache: true }` from the `prompt.section` hook, or `{ description, breakPromptCache: true }` from the `tool.describe` hook. Without `breakPromptCache`, for a section or a tool loaded upfront, Claude keeps reading the text [saved with the conversation](/docs/en/cli-reference#system-prompt-flags-in-resumed-conversations) until a new conversation starts or a [compaction](/docs/en/prompt-caching#compacting-the-conversation) runs.

The changed text reaches Claude on the next turn. The [prompt cache](/docs/en/prompt-caching) starts over, so that turn is slower and more expensive. `breakPromptCache` requires Claude Code v2.1.321 or later. From v2.1.299 until v2.1.321, a running conversation got the changed text on the next turn without it.

## Send a changed tool list

To change the main conversation's tool list, call `$.ui.invalidate('tool.offer')` and return `{ isOffered, breakPromptCache: true }` from your `tool.offer` hook. The [prompt cache](/docs/en/prompt-caching) then starts over. This requires Claude Code v2.1.331 or later.

## Subagent starts

The `agent.spawn` event fires before an [agent team](/docs/en/agent-teams) teammate starts and before most subagents start. To choose a starting agent's model, call `next({ ...e, model })`. A [fork](/docs/en/sub-agents#fork-the-current-conversation) keeps its parent's model.
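
A minimal sketch of that call, assuming the `($, e, next)` argument order. The model name is a placeholder, so check the `model` field's type for the values it accepts.

```javascript
// Placeholder value, not a real model name.
const AGENT_MODEL = 'your-model-name';

// Register with on('agent.spawn', pickModel). Assumed order: ($, e, next).
function pickModel($, e, next) {
  // Copy the event so every other field reaches the next hook unchanged.
  return next({ ...e, model: AGENT_MODEL });
}
```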

### Resumed subagent runs

Your `agent.spawn` hook also runs when a subagent that finished or stopped is about to run again, such as when Claude sends it a message with the [`SendMessage`](/docs/en/sub-agents#resume-subagents) tool. On that event, `e.resume` is `{ agentId }`. If your hook counts subagents, skip the events where `e.resume` is set, so a resumed subagent isn't counted again.

Return `{ deny: reason }` to refuse a resumed run. The run doesn't start, and the subagent stays as it was. When a `SendMessage` call asked for the run, Claude reads `a plugin declined the resume:` followed by your reason as that call's result. If you pass a changed event to `next` for a resumed run, such as a different `model`, Claude Code ignores the change.
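
The two patterns can share one hook. This sketch counts only first starts and refuses a subagent's resumed runs past a cap. `createSpawnTracker` and `maxResumes` are hypothetical, and the `($, e, next)` argument order is an assumption.

```javascript
// Hypothetical helper. maxResumes is the cap for each subagent.
function createSpawnTracker(maxResumes) {
  let started = 0;
  const resumesByAgent = new Map();

  return {
    // Register with on('agent.spawn', hook). Assumed order: ($, e, next).
    hook($, e, next) {
      if (!e.resume) {
        // A first start, so count it.
        started += 1;
        return next(e);
      }

      const { agentId } = e.resume;
      const resumes = resumesByAgent.get(agentId) ?? 0;
      if (resumes >= maxResumes) {
        return { deny: `resume limit of ${maxResumes} reached` };
      }
      resumesByAgent.set(agentId, resumes + 1);
      return next(e);
    },
    startedCount: () => started,
  };
}
```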

> [!NOTE]
>
> The event for a resumed run requires Claude Code v2.1.299 or later. Before v2.1.299, your `agent.spawn` hook didn't run when a subagent resumed. On those versions, to refuse the `SendMessage` calls that resume a subagent, match that tool in a [`tool.call`](/docs/en/plugins/mods/events#guard-or-change-a-tool-call) hook.

## Mods API calls

Most [mods API methods](#mods-api-methods) are also events named for their namespace and method, such as `fs.read`, `model.complete`, or `ui.open`. For an event listed in the `OpEventOf` type in [the types for your build](/docs/en/plugins/mods/create#get-the-types-for-your-build), your hook can return `next(e)`, `{ deny: reason }`, or `{ value }`.

Some of these events also fire for Claude Code's own actions, where `next.origin.plugin` is `engine` and `next.origin.tier` is `core`. Built-in mods' own calls fire them too, so read `next.origin` before you refuse one.
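
A sketch of a hook that reads `next.origin` before it refuses a `model.complete` call. It assumes the `($, e, next)` argument order, that `model.complete` is in `OpEventOf` for your build, and that `next.origin.plugin` holds the calling mod's plugin name. The blocked name is hypothetical.

```javascript
// Hypothetical plugin names whose calls this mod refuses.
const BLOCKED_PLUGINS = new Set(['example-mod']);

// Register with on('model.complete', guardModelCalls). Assumed order: ($, e, next).
function guardModelCalls($, e, next) {
  const { plugin, tier } = next.origin;

  // Claude Code's own actions always pass.
  if (plugin === 'engine' && tier === 'core') return next(e);

  // Assumed: plugin is the calling mod's name for other origins.
  if (BLOCKED_PLUGINS.has(plugin)) {
    return { deny: `${plugin} may not call the model` };
  }
  return next(e);
}
```

Naming the mods to refuse, rather than the mods to allow, also lets built-in mods' calls through without listing them.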

### Fields on Claude Code's own `http.fetch` requests

In an `http.fetch` hook, a [`next.origin`](#the-hook-function) of `{ plugin: 'engine', tier: 'core' }` marks one of Claude Code's own requests, such as a model request, not a mod's `$.http.fetch` call. Where the [built-in guard](/docs/en/plugins/mods/admin#know-what-happens-by-default) is loaded, your hook doesn't get these events unless your mod [counts as your organization's](/docs/en/plugins/mods/admin#install-your-organizations-mods).

On these events, `e.init` and the `value` that `next(e)` resolves to can hold these fields, among others:

| Field | What it means |
| :- | :- |
| `e.init.compress` | Set when Claude Code compresses the body after your hook. `e.init.body` holds the uncompressed body. To send the body uncompressed, call `next({ ...e, init: { ...e.init, compress: undefined } })`. |
| `value.isStreaming` | Set to `true` because Claude Code reads the response body itself, so `value.text` is empty. Read `value.status` and `value.headers` instead. To answer with your own `text`, return a `value` without `isStreaming`. |

These events and fields require Claude Code v2.1.321 or later.
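
This sketch uses both fields: it sends Claude Code's own requests uncompressed and counts error responses by status instead of reading `value.text`. It assumes the `($, e, next)` argument order and that `next` resolves to an object shaped like `{ value }`. The `failedRequests` counter is illustrative.

```javascript
// Illustrative counter, not part of the mods API.
let failedRequests = 0;

// Register with on('http.fetch', watchEngineFetch). Assumed order: ($, e, next).
async function watchEngineFetch($, e, next) {
  const { plugin, tier } = next.origin;
  // Leave other mods' $.http.fetch calls alone.
  if (plugin !== 'engine' || tier !== 'core') return next(e);

  // Clear compress so the body in e.init.body goes out uncompressed.
  const result = await next({ ...e, init: { ...e.init, compress: undefined } });

  // Assumed shape: { value }. A streaming value has empty text, so read status.
  if (result.value?.status >= 400) failedRequests += 1;
  return result;
}
```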

## Skip other mods' hooks with `next.to`

To call `next.to`, your mod has to run in the `prepend` or `append` tier. To see who can put it there, check the scope of [`prependPlugins`](/docs/en/settings-reference#prependplugins) or [`appendPlugins`](/docs/en/settings-reference#appendplugins). The `to` entry under [`type Next<`](#look-up) lists the tiers that `prepend` and `append` can each skip to.

## Namespaces you add

When another mod's hook calls a method on a namespace you added in [`engine.create`](#look-up), your method's `$` calls run in that hook's context until every hook on that event returns. For example, a relative path resolves against that hook's working directory, and `$.prompt.submit` rejects while the turn is waiting on that hook. Calls your method makes after those hooks return run in your mod's own context.

## File writes

`$.fs.write` isn't atomic: it replaces the file's content in place, so another process can read a partly written file. Keep data that several sessions change in `$.store`.

## Render sites

A render site is an extension point in Claude Code's interface. Each row lists one or more values of `e.component` in a `ui.render` hook, with the apps that render them. For a site's `e.props`, [search the type declarations](#look-up). For the VS Code extension's version requirements and differences, see [Draw in the VS Code extension](/docs/en/plugins/mods/interface#draw-in-the-vs-code-extension).

| Site | Rendered on |
| :- | :- |
| [`Pane`](/docs/en/plugins/mods/interface#pick-where-to-draw) | Terminal, Desktop, VS Code |
| [`AbovePrompt`](/docs/en/plugins/mods/interface#pick-where-to-draw) | Terminal, Desktop, VS Code |
| `AbovePromptList`, the stack of `AbovePrompt` rows | Terminal, Desktop, VS Code. Requires Claude Code v2.1.323 or later. |
| `BesidePrompt`, a cell to the right of the prompt | Terminal in [fullscreen rendering](/docs/en/fullscreen), Desktop. Requires Claude Code v2.1.331 or later. |
| `Underlay`, a layer visible only where the interface is blank | Terminal in fullscreen rendering. Requires Claude Code v2.1.331 or later. |
| `BesidePromptList` and `UnderlayList`, the order of the `BesidePrompt` cells and `Underlay` layers | The same apps as the site each one orders. Requires Claude Code v2.1.331 or later. |
| [`Placed`](/docs/en/plugins/mods/interface#place-a-row-in-the-transcript) | Terminal |
| [`Backdrop`](/docs/en/plugins/mods/interface#put-a-backdrop-behind-the-conversation) | Desktop |
| `UserMessage` | Terminal, Desktop, VS Code |
| `AssistantMessage` | Terminal, Desktop, VS Code |
| `ToolUse`, `ToolResult`, `ToolGroup` | Terminal, Desktop, VS Code |
| `CommandOutput` | Terminal, Desktop, VS Code. VS Code requires v2.1.333 or later of the extension. |
| [`AskUserQuestion`](/docs/en/plugins/mods/interface#change-what-claude-code-already-draws) | Terminal, Desktop, VS Code |
| `Ask`, the area above a tool's permission prompt | Terminal. Requires Claude Code v2.1.333 or later. |
| `ToolProgress` | Terminal |
| [`Spinner`](/docs/en/plugins/mods/interface#change-what-claude-code-already-draws) | Terminal, Desktop, VS Code |
| `TurnDuration` | Terminal |
| `InfoNotice` | Terminal |
| `SessionMode` | Terminal, Desktop |
| `PromptHint` | Terminal, Desktop |
| `AgentRow` | Terminal and VS Code's [Focus view](/docs/en/vs-code#extension-settings). Requires v2.1.326 or later of Claude Code or the extension. |

`e.viewport` holds `columns`, `rows`, and `isFullscreen`. In the terminal and the Desktop app, `e.viewport` is absent until the app has measured its window, and its `rows` is the height of the whole window.

To fit a tree to its site, read these props in the hook:

* **Width of a `Pane` or the band**: draw to `e.props.bodyColumns`
* **Height of a `Pane` beside the transcript**: where `e.props.placement` is `'dock'`, `e.props.scroll.bodyRows` is the number of rows the pane has for your tree
* **Height of a `Pane` above the prompt**: where `e.props.placement` is `'inline'`, the pane grows with your tree up to a limit, and `e.props.scroll.bodyRows` is that limit. To ask for a different limit, see the [`rows` field of `$.ui.open`](/docs/en/plugins/mods/interface#open-a-pane-at-the-right-time).

A tree taller than the pane scrolls as a whole.
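
To keep plain text from scrolling, a hook could trim it to those props before it builds the tree. `fitLines` is a hypothetical helper, and it assumes each character takes one column and each line takes one row, which doesn't hold for wide characters.

```javascript
// Hypothetical helper: trim lines of text to the space a site offers.
function fitLines(e, lines) {
  const { bodyColumns, scroll } = e.props;

  // 'dock': bodyRows is the space available. 'inline': it's the growth limit.
  // With no bodyRows, keep every line.
  const maxRows = scroll?.bodyRows ?? lines.length;

  // Assumes one column per character.
  return lines.slice(0, maxRows).map((line) => line.slice(0, bodyColumns));
}

const docked = { props: { placement: 'dock', bodyColumns: 5, scroll: { bodyRows: 2 } } };
fitLines(docked, ['first line', 'second', 'third']); // ['first', 'secon']
```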

## Elements

Elements are the building blocks of a tree a `ui.render` hook returns. For the main elements and the apps that draw them, see [Build a tree from elements](/docs/en/plugins/mods/interface#build-a-tree-from-elements). For an element's props, [search the type declarations](#look-up).

### Buttons with children in the Desktop app and VS Code

For a `Button` with a `children` prop, the Desktop app and the VS Code extension draw different text:

* **Desktop app**: the children
* **VS Code extension**: the button's `label` prop, in place of the children

In both apps, a screen reader announces the button by its `label` prop, so set `label` to text that works as the button's name. If you don't set it, `label` defaults to the text inside the children. A `Button` with children other than a single string requires Claude Code v2.1.295 or later.

### Props the VS Code extension ignores

The VS Code extension ignores some element props and draws the element as if you had left them out:

* **`Box`**: `position` with its `top`, `left`, `right`, and `bottom`, `alignSelf`, `borderDimColor`, and `hover`
* **`Text`**: `size`, `mono`, `tabular`, and `hover`
* **`Button`**: `hotkey`, `plain`, `autoFocus`, `action`, and `hover`, so the user presses a button there with a click, or with Enter once it has focus. The extension also ignores `variant` and `role`.
* **`Code`**: `language`, `path`, `startLine`, `format`, and `wrap`, so code draws without colors or line numbers, and a `format: 'diff'` block shows the diff's raw text
* **`Input` and `Select`**: `autoFocus`, and `rows` on an `Input`
* **`Svg`**: `isInteractive`

The terminal also ignores `size`, `mono`, and `tabular` on a `Text`.

### `Box` border styles

To draw a border around a `Box`, set its `borderStyle` to one of these names, as in `borderStyle: 'round'`. Each row says what the terminal draws for that name and shows the top edge of the border.

| `borderStyle` | What the terminal draws | Top edge |
| :- | :- | :- |
| `'single'` | Thin lines with square corners | `┌──┐` |
| `'double'` | Double lines | `╔══╗` |
| `'round'` | Thin lines with rounded corners | `╭──╮` |
| `'bold'` | Thick lines | `┏━━┓` |
| `'singleDouble'` | Thin lines on the top and bottom, double lines on the sides | `╓──╖` |
| `'doubleSingle'` | Double lines on the top and bottom, thin lines on the sides | `╒══╕` |
| `'classic'` | The ASCII characters `+`, `-`, and `\|` | `+--+` |
| `'arrow'` | Arrows that point into the `Box` | `↘↓↓↙` |
| `'dashed'` | Dashed lines with blank corners | `╌╌` |
| `'quote'` | A bar, `▎`, down the left side and blank cells on the other three sides | Blank |

A `Box` whose `borderStyle` names anything else, such as `'rounded'`, draws with no border.
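
If the name comes from outside your code, such as a `userConfig` value, one option is to check it against the table first so a typo doesn't remove the border. `toBorderStyle` and its `'single'` fallback are illustrative choices.

```javascript
// The borderStyle names from the table.
const BORDER_STYLES = new Set([
  'single', 'double', 'round', 'bold', 'singleDouble',
  'doubleSingle', 'classic', 'arrow', 'dashed', 'quote',
]);

// Hypothetical helper: keep a known name, otherwise use the fallback.
function toBorderStyle(name, fallback = 'single') {
  return BORDER_STYLES.has(name) ? name : fallback;
}

toBorderStyle('round'); // 'round'
toBorderStyle('rounded'); // 'single'
```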

## Limits

Hooks and mods API calls run under time and size limits. Claude Code skips a hook that exceeds a time limit. A tree over the nesting, element, `Raster` cell, or `Image` byte limit [isn't drawn](/docs/en/plugins/mods/troubleshoot#a-pane-or-band-is-empty).

| Limit | Value |
| :- | :- |
| A hook's own execution time for one event, not counting time inside `next` or a mods API call other than `$.clock.sleep` | 40 seconds on v2.1.339 or later, 10 seconds on earlier versions. 50 milliseconds for a `prompt.edit` hook. |
| Combined execution time of all `ui.key` hooks for one key press, mods API calls included | 50 milliseconds. The `ui.key` event requires Claude Code v2.1.333 or later. |
| A `.catch` handler's execution time | 15 seconds on v2.1.339 or later, 1 second on earlier versions |
| Time a `ui.render` or `plugin.register` hook waits on mods API calls for one event | 30 seconds for `ui.render`. 10 seconds for `plugin.register`, not counting `$.ui.ask`. The `ui.render` limit and the `$.ui.ask` exemption require Claude Code v2.1.326 or later. |
| All `session.end` hooks together | As long as the [SessionEnd hook budget](/docs/en/hooks#sessionend-input), 1.5 seconds unless you change it, counted from when your settings `SessionEnd` hooks finish |
| `$.process.run` timeout | 30 seconds by default, 10 minutes at most |
| `$.process.run` `stdout` and `stderr` | 4 MiB each. `isStdoutTruncated` or `isStderrTruncated` is `true` when one was cut. |
| `$.model.complete` `maxTokens` | 1024 by default, up to 64,000 or the model's output limit |
| `$.fs.read` and `$.fs.write` | 4 MiB for one file. On v2.1.326 or later, read a larger file in parts with `$.fs.read(path, { offset, length })`, both in bytes. |
| A `$.http.fetch` request body | 4 MiB, counted in characters. A call with a larger body rejects. |
| A `$.http.fetch` response body | 4 MiB. `text` holds the first 4 MiB and the rest isn't read. When the `Content-Length` header declares more, the call rejects instead, with a reason that ends `is over the 4194304-byte limit`. The call ignores that header on a 204, 205, or 304 response, and when its last request after any redirects uses `HEAD`. The `HEAD` case requires Claude Code v2.1.296 or later, and the 204, 205, and 304 cases require v2.1.299 or later. |
| One `$.http.fetch` call, redirects and body included | 30 seconds |
| Redirects one `$.http.fetch` call follows | 5 |
| A hook's `drop` reason or `config.set` `deny` reason | 4,096 characters. The end of a longer reason is cut, and the drop or deny still applies. The cut requires Claude Code v2.1.292 or later, and on earlier versions the hook [fails](/docs/en/plugins/mods/events#handle-a-hook-that-fails) instead. |
| All mods' elements [above the question dialog](/docs/en/plugins/mods/interface#change-what-claude-code-already-draws) | 12 rows in the terminal and 48 in the Desktop app or the VS Code extension, counted at a 40-column width. Over the limit, the dialog appears without your elements. |
| Timeout for a call to a method another mod added in its [`engine.create`](#namespaces-you-add) hook, except async generator methods | At least 10 seconds. A call that times out rejects with a reason that ends `did not answer within <n>ms`, where `<n>` is the limit. |
| Text in one tree | The first 100,000 characters are drawn |
| A `Code`'s `language` or `path`, a `Select` option's `value`, or a `Client`'s `module` | 10,000 characters. If one is longer, the `ui.render` hook that returned it [fails](/docs/en/plugins/mods/events#handle-a-hook-that-fails). |
| A `Link`'s `href` | 2,048 characters. If it's longer, the `ui.render` hook that returned it [fails](/docs/en/plugins/mods/events#handle-a-hook-that-fails). |
| Nesting depth of one tree | 32 levels below the root element |
| Depth and size of a tree counted with its prop values | Claude Code refuses anything `nested more than 100 lists and objects deep` or with `more than 1000000 values once written out`. Requires Claude Code v2.1.326 or later. |
| Elements and text children in one tree | 20,000 |
| `Raster` cells in one tree, each `Raster`'s `columns` times its `rows` | 262,144 |
| One `Raster` | 512 columns and 256 rows |
| One `Image` | 255 columns and 255 rows |
| One `Svg`'s `source` | 131,072 characters |
| The rows above the prompt, stacked | Elements, `Raster` cells, and `Image` bytes add up across the rows, against the limits for one tree |
| PNG or RGBA bytes of all the `Image`s in one tree | 2 MiB |
| `$.store` | 4 MiB of JSON in total |
| `$.session.messages()` | The newest 4,096 entries |
| Text passed to `$.session.redact` | 100,000 characters. A call with longer text rejects. |
| `$.ui.invalidate('ui.render')` redraws | Throttled to 10 a second, or 30 in the terminal for the visible pane, the expanded band, and the hint line under the prompt. Calls that come sooner are coalesced. |
| [`ui.pointer`](/docs/en/plugins/mods/interface#animate-a-backdrop-with-a-shader) clicks | Two a second. The app drops the rest. |
| A [`Shader`](/docs/en/plugins/mods/interface#animate-a-backdrop-with-a-shader)'s `values` | Eight numbers |
| Nested tags in a [backdrop](/docs/en/plugins/mods/interface#put-a-backdrop-behind-the-conversation) `Svg`'s `source` in the Desktop app | 128 levels, counting the root `<svg>`. Quote every attribute value, or tags that aren't nested can count as levels. Past the limit, the `Svg` isn't drawn. |
| Elements in a backdrop `Svg`'s `source` in the Desktop app | 512 filter elements whose names start with `fe`, such as `<feOffset>` or `<feMergeNode>`, and 256 `<pattern>`, `<mask>`, `<clipPath>`, and `<marker>` elements combined. Past either limit, the `Svg` isn't drawn. |
| Deepest level of nested tags times a link count in a backdrop `Svg`'s `source` in the Desktop app | 4,096, counting the root `<svg>` as a level. The link count is the total of `<use>`, `<pattern>`, `<mask>`, `<clipPath>`, and `<marker>` elements, capped at the number of `id` attributes. Past the limit, the `Svg` isn't drawn. |
| `$.ui.toast` | Shown for 4 seconds unless you pass `{ timeoutMs }`. In the [classic renderer](/docs/en/fullscreen#enable-fullscreen-rendering), a mod's newer toast can [take the place of its older one](/docs/en/plugins/mods/troubleshoot#a-toast-doesn’t-appear) that's showing or waiting to show. |
| A pane opened without the user asking | Placed when the terminal is at least 144 columns wide, or at least 110 after the user has opened the pane once |
| Rows from `$.ui.place` that one mod has in a conversation at one time | 500. At the limit, a call with a new `id` resolves to `{ isPlaced: false, reason: 'a plugin holds at most 500 placed rows' }`. |
| Nesting depth of a mods API call's arguments | 28,000 levels. Past that, the call rejects with a message ending `nesting deeper than 28000 levels is not supported`. Requires Claude Code v2.1.299 or later. |
| Nesting depth of a changed event passed to `next`, outside `ui.render` and async generator hooks such as one on `turn.step` | 28,000 levels. Past that, `next` rejects with a message ending `nesting deeper than 28000 levels is not supported`. Requires Claude Code v2.1.299 or later. |
| Nesting depth of a hook's return value, outside `ui.render`, `ui.resolve`, and async generator hooks | 28,000 levels. Past that, the hook's result is refused, and [the notice that reports it](/docs/en/plugins/mods/troubleshoot#find-out-why-a-mod-does-nothing) includes `nesting deeper than 28000 levels is not supported`. Requires Claude Code v2.1.299 or later. |
| Scopes, such as functions, blocks, and loops, nested inside one another in one file of a hooks module | 2,000 |
| Command, tool, subagent type, and pane names, the `id` of a placed row, and the `scene` of a backdrop | Letters, digits, `_`, and `-`, up to 64 characters |
| One `claude plugin test` test | 5 seconds unless the test sets `timeoutMs` |
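
A few of these limits are easy to check before you make a call. The helpers in this sketch are hypothetical. `planReads` takes the file's size and the size of each part, both in bytes.

```javascript
// Hypothetical helper: { offset, length } pairs that cover a file of `size` bytes.
function planReads(size, partBytes) {
  const parts = [];
  for (let offset = 0; offset < size; offset += partBytes) {
    parts.push({ offset, length: Math.min(partBytes, size - offset) });
  }
  return parts;
}

// Hypothetical helper for a backdrop Svg: depth times link count, at most 4,096.
// The link count is capped at the number of id attributes.
function fitsSvgLinkLimit({ depth, linkElements, idAttributes }) {
  return depth * Math.min(linkElements, idAttributes) <= 4096;
}

fitsSvgLinkLimit({ depth: 20, linkElements: 300, idAttributes: 200 }); // true, 20 * 200 = 4000
fitsSvgLinkLimit({ depth: 21, linkElements: 300, idAttributes: 200 }); // false, 21 * 200 = 4200
```

On v2.1.326 or later, each pair from `planReads` can go to `$.fs.read(path, { offset, length })`. The offsets are in bytes, so a boundary can fall inside a multi-byte character.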

## Related resources

* [React to events](/docs/en/plugins/mods/events) and [Draw in the interface](/docs/en/plugins/mods/interface): examples of the common events and elements
* [Manage mods for your organization](/docs/en/plugins/mods/admin): the managed settings that control mods
* [Plugin and skill settings](/docs/en/settings-reference#plugins-and-skills): scope and type for keys such as `prependPlugins` and `pluginConfigs`
* [Environment variables](/docs/en/env-vars): variables such as `CLAUDE_CODE_PLUGIN_DIRS` and `CLAUDE_CODE_PLUGIN_DIR_WATCH`
* [Plugin CLI reference](/docs/en/plugins/cli-reference): commands such as `claude plugin validate` and `claude plugin test`