# Test a mod
Source: https://code.claude.com/docs/en/plugins/mods/test

Write automated tests for a Claude Code mod that fire events, stub Claude Code's answers, and press buttons, with no session, sign-in, or network.

You can write automated tests for a mod and run them from your shell with [`claude plugin test`](/docs/en/plugins/cli-reference#plugin-test). A test fires the events your hooks handle and checks what the hooks did, so you catch a problem before it reaches a session. The first example tests the mod from [Create a mod](/docs/en/plugins/mods/create).

## Write a test

A test loads your mod, sends events through its hooks the way Claude Code would, and checks what the hooks did, without a session, a sign-in, or a network. You run tests from your shell with `claude plugin test`, and each test file imports the test kit, a test library in the `claude-code/testing` module.

Give each test file a name that ends in `.test.ts`, such as `first-mod.test.ts`, and save it anywhere in the plugin directory. Every test file needs at least one `test()`, or the run fails with `declares no test(): nothing ran`. A test file can import your mod's own files and sibling `.ts` helpers, so you can unit test plain functions, such as a game's rules, without the kit.
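
As a minimal sketch of such a plain function, here is a hypothetical helper that holds the rules of rock, paper, scissors. The names `Move`, `BEATS`, and `judge` are invented for illustration:

```typescript
// Hypothetical helper: game rules that make no mods API calls
export type Move = 'rock' | 'paper' | 'scissors'

// Each move maps to the move it beats
const BEATS: Record<Move, Move> = { rock: 'scissors', paper: 'rock', scissors: 'paper' }

// Report the round from the first player's side
export function judge(mine: Move, theirs: Move): 'win' | 'lose' | 'draw' {
  if (mine === theirs) return 'draw'
  return BEATS[mine] === theirs ? 'win' : 'lose'
}
```

A test file could import `judge` and check it directly inside a `test()` body, as in `expect(judge('rock', 'scissors')).toBe('win')`.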

The following test fires two tool calls, runs the `/tally` command from [Create a mod](/docs/en/plugins/mods/create), and checks that the reply counts both. The first statement in the test body registers a [stub](#stub-what-claude-code-would-answer), which answers the tool calls in Claude Code's place. Save the test as `first-mod/tests/first-mod.test.ts`:

```typescript first-mod/tests/first-mod.test.ts theme={null}
import { expect, test } from 'claude-code/testing'

test('/tally reports the tool calls the mod has seen', async ($, on) => {
  // Answer each tool call in Claude Code's place, so no tool runs
  on('tool.call', () => ({ result: 'ok' }))

  // Fire two tool calls, which the mod's tool.call hook counts
  await $.tool.call({ tool: 'Bash', command: 'ls' })
  await $.tool.call({ tool: 'Read', file_path: 'README.md' })

  // Run /tally and check the text its hook returns
  const answer = await $.command.run({ command: 'tally', args: '' })
  expect(answer.text).toBe('Claude has made 2 tool calls since this mod loaded')
})
```

In your shell, run the tests from the `first-mod` directory:

```bash theme={null}
claude plugin test
```

The output names each test and whether it passed, with timings that vary from run to run:

```text theme={null}
tests/first-mod.test.ts:
(pass) /tally reports the tool calls the mod has seen [22.87ms]

 1 pass
 0 fail
Ran 1 test across 1 file. [0.19s]
```

Each `$.tool.call` went through the mod's [`tool.call`](/docs/en/plugins/mods/events#guard-or-change-a-tool-call) hook, which added one to its count and passed the call on to the stub. No `ls` ran and no file was read. `$.command.run` then went to the mod's [`command.run`](/docs/en/plugins/mods/api#add-a-command) hook, and `answer` is the object that hook returned.

`claude plugin test` exits with status 1 when a test fails, so it works in CI. If your own mods can't load in the shell where you run the command, it prints a line that starts with `claude plugin test: hooks modules are turned off` and gives the reason, then exits with status 1.
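
Both cases exit with the same status, so a CI script has to read the output to tell them apart. This is one possible way to do that. The `classifyRun` helper is hypothetical, and it assumes a passing run exits with status 0:

```typescript
export type Outcome = 'passed' | 'mods-off' | 'failed'

// The start of the line printed when mods can't load in this shell
const MODS_OFF = 'claude plugin test: hooks modules are turned off'

// Hypothetical helper: status is the exit code, output is everything the command printed
export function classifyRun(status: number | null, output: string): Outcome {
  // Assumption: a run in which every test passes exits with 0
  if (status === 0) return 'passed'
  const lines = output.split(/\r?\n/)
  return lines.some((line) => line.startsWith(MODS_OFF)) ? 'mods-off' : 'failed'
}
```

Passing standard output and standard error together as `output` avoids depending on which stream the line is written to.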

### Stub what Claude Code would answer

No model, store, or tool runs in a test, so wherever your mod expects Claude Code to answer, the test supplies the answer with a stub. A test function receives two arguments, one to fire events and one to register stubs:

* **`$`**: the test's own `$`, which acts as Claude Code. It isn't the [mods API](/docs/en/plugins/mods/reference#mods-api-methods) that a hook receives. Each of its methods fires the event of the same name, sends it through your mod's hooks, and resolves to the result: `$.tool.call({ tool: 'Bash', command: 'ls' })` fires `tool.call`. `$.command.run`, `$.prompt.submit`, `$.session.start`, and `$.turn.complete` work the same way, and `$.classic.Stop` and the other `$.classic` methods fire a [settings hook event](/docs/en/plugins/mods/events#hook-the-settings-hook-events). A test can't fire a mods API call such as `ui.close` directly. Trigger it through your mod, for example by pressing the button that closes the pane.
* **`on`**: call it to register stubs, which are hooks that answer in Claude Code's place. Name a stub for a mods API call without the `$.`, so a stub registered as `store.get` answers your mod's `$.store.get`. When your mod calls [`$.model.complete`](/docs/en/plugins/mods/api#call-a-model) or [`$.store.get`](/docs/en/plugins/mods/interface#keep-state), a stub supplies the answer.

This example stubs a model call. The hook belongs to a mod named `grader`, and handles a `/grade` command that sends a sentence to a model and reports whether the reply starts with `PASS`. The file holds only the hook under test, so the mod also needs a `plugin.json` and a `hooks.json`, as in [Create a mod](/docs/en/plugins/mods/create#write-a-mod-yourself). To type `/grade` in a session, the mod also has to [register the command](/docs/en/plugins/mods/api#add-a-command):

```javascript grader/hooks/register.js theme={null}
export function register(on) {
  on('command.run', { command: 'grade' }, async ($, e) => {
    // e.args is the text typed after /grade
    const reply = await $.model.complete({
      model: 'haiku',
      system: 'Grade the sentence. Start your reply with PASS or FAIL.',
      prompt: e.args,
    })
    const passed = reply.isAnswered && reply.text.startsWith('PASS')
    return { text: passed ? 'Passed' : 'Try again' }
  })
}
```

This test stubs the model call to check what the hook does with a passing reply:

```typescript grader/tests/grader.test.ts theme={null}
import { expect, test } from 'claude-code/testing'

test('a passing grade is reported', async ($, on) => {
  // Answer the mod's $.model.complete call with a fixed reply, so no model runs
  on('model.complete', () => ({
    value: {
      isAnswered: true,
      text: 'PASS\nNice sentence.',
      usage: { input_tokens: 10, output_tokens: 5, cache_read_input_tokens: 0, cache_creation_input_tokens: 0 },
    },
  }))

  // Run /grade, which makes the mod call the model
  const answer = await $.command.run({ command: 'grade', args: 'The cat sat on the mat.' })
  expect(answer.text).toBe('Passed')
})
```

The test passes because the hook's `reply` is the object under `value`, whose `text` starts with `PASS`. To check the other branch, add a second test whose stub returns a `text` that starts with `FAIL`, and expect `Try again`.
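
The two tests differ only in the reply text, so a small factory can build both stubs. This sketch reuses the reply shape from the test above, and the name `modelStub` is hypothetical:

```typescript
// Hypothetical helper: builds a model.complete stub that answers with the given text
export function modelStub(text: string) {
  return () => ({
    // The object under value is what $.model.complete resolves to in the mod
    value: {
      isAnswered: true,
      text,
      // Placeholder counts, since the grader hook doesn't read usage
      usage: { input_tokens: 0, output_tokens: 0, cache_read_input_tokens: 0, cache_creation_input_tokens: 0 },
    },
  })
}
```

The second test would then register `on('model.complete', modelStub('FAIL\nNo verb.'))`, run `/grade`, and check `expect(answer.text).toBe('Try again')`.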

A stub for a mods API call returns an object with a `value` field, which holds what the call resolves to in your mod: `{ value: 7 }` makes `$.store.get` resolve to `7`. A stub for one of Claude Code's events, such as [`turn.step`](/docs/en/plugins/mods/reference#turns) or `tool.call`, returns that event's own result, such as `{ result: 'ok' }`. Stubs for `$.session.send` and `$.prompt.fill` also return their event's result. [Look up what a stub returns](#look-up-what-a-stub-returns) shows which form each common name takes.

A failed test's output includes a block headed `the engine reported:`. These errors appear there when a stub is wrong or missing:

* `returned neither { value } nor { deny }`: a stub for a mods API call returned a bare value, which fails the test
* `no implementation for` followed by a name: your mod made that call and no stub answers it
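
One way to avoid the first error is to build stubs for mods API calls through wrappers that always return one of the two accepted shapes. The helpers `answers` and `denies` in this sketch are hypothetical, not part of the kit:

```typescript
// Hypothetical helper: wraps whatever pick returns in { value }
export function answers<E, T>(pick: (e: E) => T) {
  return (_$: unknown, e: E) => ({ value: pick(e) })
}

// Hypothetical helper: returns { deny } with the given reason
export function denies(reason: string) {
  return () => ({ deny: reason })
}
```

With these, `on('store.get', answers(() => 7))` answers `$.store.get` with `7`. They don't suit stubs for events such as `tool.call`, which return the event's own result.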

The kit also exports ready-made mocks for the clock, the store, environment variables, and rows appended to the conversation:

* **`mock.clock(on)`**: answers [`$.clock`](/docs/en/plugins/mods/api#run-work-in-the-background) and returns a mock clock that your test advances, so a test of a timer doesn't wait.
* **`mock.store(on, { count: 7 })`**: answers `$.store` from a store that starts with those entries. It returns nothing, so to check what your mod saved, write the two `store` stubs yourself as the [drawing test](#test-a-drawing) does.
* **`mock.env(on, { CI: 'true' })`**: answers `$.env.get` from those variables.
* **`mock.session(on)`**: returns a mock session whose `appended()` method lists the rows your mod added with [`$.session.append`](/docs/en/plugins/mods/reference#session), oldest first; it requires Claude Code v2.1.293 or later.
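
If several tests need to read back what the mod saved, the two `store` stubs can live in a sibling helper. This is a minimal sketch that uses the `e.key` and `e.value` fields shown in the drawing test. The name `storeStubs` is hypothetical:

```typescript
// Hypothetical helper: a Map-backed pair of stubs for store.get and store.set
export function storeStubs(initial: Record<string, unknown> = {}) {
  // The test reads this Map to see what the mod saved
  const saved = new Map<string, unknown>(Object.entries(initial))
  return {
    saved,
    // Answers $.store.get with the stored value, or undefined for a missing key
    get: (_$: unknown, e: { key: string }) => ({ value: saved.get(e.key) }),
    // Records the write, then answers $.store.set with undefined
    set: (_$: unknown, e: { key: string; value: unknown }) => {
      saved.set(e.key, e.value)
      return { value: undefined }
    },
  }
}
```

A test could call `const store = storeStubs({ count: 7 })`, register `on('store.get', store.get)` and `on('store.set', store.set)`, and later check `store.saved.get('count')`.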

### Follow the test kit's rules

* **Register every stub before the test's first call on `$`.** Calling `on` after that throws an error such as `on("ui.render") after the test first called $`.

* **[`session.start`](/docs/en/plugins/mods/api#add-a-command-or-a-tool) doesn't run by itself.** Each test starts with your module freshly loaded and none of its hooks called, so module-level variables hold their initial values. If a hook depends on what `session.start` sets up, fire it first:

  ```typescript theme={null}
  // Answer the event after your hook passes it on with next(e)
  on('session.start', () => ({ cwd: '/work' }))
  // Answer the $.command.register call your hook makes
  on('command.register', () => ({ value: undefined }))
  // Fire the event, which runs your session.start hook
  await $.session.start({ surface: 'terminal', isInteractive: true, cwd: '/work' })
  ```

  The second stub answers the `$.command.register` call that a `session.start` hook such as the [tutorial's](/docs/en/plugins/mods/create#write-a-mod-yourself) makes. Without it, that call rejects with `no implementation for command.register` and the kit skips your hook, so nothing after the call in the hook runs. The test doesn't fail at that point. The skipped hook is listed under `the engine reported:` only if a later check fails.

* **Register a `ui.render` stub to choose what `next(e)` returns.** When your [`ui.render`](/docs/en/plugins/mods/interface#pick-where-to-draw) hook returns `next(e)`, for example to draw nothing while Claude is idle, the [mount](#test-a-drawing) succeeds with no stub. To make `next(e)` return an element you pick, register a stub that returns it as plain data:

  ```typescript theme={null}
  // Stands for what Claude Code would draw at the site
  on('ui.render', () => ({ type: 'Text', props: {}, children: ['drawn by Claude Code'] }))
  ```

  Where the site [can draw that element](/docs/en/plugins/mods/interface#change-what-claude-code-already-draws), `ui.find({ type: 'Text' })` returns it when your hook returned `next(e)`. For the band on v2.1.323 or later, pass a matcher that names your mod, such as `{ plugin: 'my-mod' }`, as the second argument to `on`. Without the matcher, the stub doesn't answer your `next(e)`. Before v2.1.321, the mount fails with `no implementation for ui.render` unless you register the stub.

* **A stub for `turn.step` is an async generator**, and the test reads the stream to its end to get the result:

  ```typescript theme={null}
  on('turn.step', async function* ($, e) {
    // Each yield is one piece of the model's streamed reply
    yield { kind: 'text', index: 0, text: 'ok' }
    // The return value is the result of the whole request
    return { turnId: e.turnId, index: e.index, answer: 'ok', toolUses: [], stopReason: 'end_turn', usage: null }
  })

  // Fire one request to the model, which runs your turn.step hook
  const stream = $.turn.step({ turnId: 't', index: 0, model: 'claude-test', messageCount: 1 })
  // Read every piece until the stream says it's done
  let step = await stream.next()
  while (step.done !== true) step = await stream.next()
  const result = step.value
  ```

  When the loop ends, `result` is the object the stub returned, after your `turn.step` hook has had the chance to change it. Here `result.answer` is `'ok'`.

* **Fire a tool call with the tool's name and arguments as fields**, such as `await $.tool.call({ tool: 'Bash', command: 'ls' })`, and register a `tool.call` stub that returns `{ result }`.
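
The `turn.step` loop above discards the streamed pieces. To check them as well as the final result, one option is a helper like this sketch. The name `drain` is hypothetical, and it assumes only that the stream has the `next()` method used above:

```typescript
// Hypothetical helper: reads a stream to its end
export async function drain<T, R>(stream: AsyncIterator<T, R>): Promise<{ pieces: T[]; result: R }> {
  const pieces: T[] = []
  let step = await stream.next()
  while (step.done !== true) {
    // Each yielded piece arrives with done set to false
    pieces.push(step.value)
    step = await stream.next()
  }
  // The final step carries the generator's return value
  return { pieces, result: step.value }
}
```

The helper calls `next()` by hand because a `for await` loop sees only the yielded pieces and drops the return value.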

### Look up what a stub returns

[`$.ui.invalidate`](/docs/en/plugins/mods/interface#redraw-when-something-changes), [`$.state`](/docs/en/plugins/mods/interface#keep-state), and `$.session.append` calls need no stub. For `$.clock` calls, use `mock.clock(on)`, or your mod's `$.clock.now()` fails with `no implementation for clock.now`. Every call that fails with `no implementation for` needs a stub, even when the test passes, because a passing test [can hide](#follow-the-test-kit’s-rules) that error.

This table lists the stubs that mods need most often. The first column is the call your mod makes or the event it passes on with `next(e)`. The second is the function to pass to `on` under that name, so the `$.store.get` row becomes `on('store.get', ($, e) => ({ value: saved.get(e.key) }))`. A `'...'` in a stub marks text for you to fill in:

| Your mod calls or passes on | Stub |
| :- | :- |
| `$.command.register`, `$.tool.register`, `$.ui.toast`, `$.ui.log`, `$.ui.status`, `$.ui.close`, `$.store.set` | `() => ({ value: undefined })`. For `ui.toast` and `ui.log`, the text is `e.text`. |
| `$.store.get` | `($, e) => ({ value: saved.get(e.key) })` |
| `$.fs.read` | `($, e) => ({ value: e.path.endsWith('notes.md') ? '# Notes' : '' })`. `e.path` arrives as an absolute path, so compare with `endsWith`. |
| `$.ui.open` | `() => ({ value: { isPlaced: true } })` |
| `$.ui.ask` | A `tool.call` stub, because the question reaches it as a call to the `AskUserQuestion` tool: `($, e) => ({ result: { answers: { [e.questions[0].question]: 'Run it' } } })`. Check `e.tool` first if your mod passes on other tool calls. |
| `$.model.complete` | `() => ({ value: { isAnswered: true, text: '...', usage } })` |
| `$.process.run` | `($, e) => ({ value: { exitCode: 0, stdout: '...', stderr: '' } })`. `e.argv` is the argument list and `e.init` holds `cwd` and `timeoutMs`. |
| To fail a call whose stub returns `{ value }` | `() => ({ deny: 'the reason' })`, which makes the call reject in your mod. `ui.toast`, `ui.log`, and `ui.status` don't reject. A stub that throws is skipped. |
| `session.start` | `() => ({ cwd: '/work' })` |
| `turn.start` | `($, e) => ({ turnId: e.turnId })` |
| `tool.call` | `() => ({ result: '...' })` |
| `turn.complete` | `() => ({ text: '' })`. Fire it with `$.turn.complete({ turnId: '...', reason: 'answer', answer: '...', durationMs: 0, isAborted: false })`. |
| `prompt.submit` | `($, e) => ({ text: e.text })` |
| `prompt.fill` | `() => ({ isFilled: true })` |
| `$.prompt.read` | `() => ({ value: { text: '...', cursor: 0 } })` |
| `$.ui.copy` | `() => ({ value: { isCopied: true } })` |
| `$.ui.notify` | `() => ({ value: { isSent: true, channel: 'terminal_bell' } })`. The text is `e.text` and the title is `e.title`. |
| `$.session.messages` | `() => ({ value: [{ role: 'assistant', text: '...', toolUses: [] }] })` |
| `$.session.id`, `$.agent.list` | `() => ({ value: 'abc123' })`, `() => ({ value: [] })` |
| `session.send` | `() => ({ isDelivered: true })`. `e.to` arrives as a string even when your mod passed `{ sessionId }`. |
| `session.receive` | `($, e) => ({ text: e.text })`. Fire it with `$.session.receive({ origin: { kind: 'peer-send-message' }, text })`. |
| `ui.render` | `() => ({ type: 'Text', props: {}, children: ['...'] })`. For the band, see the matcher in [Follow the test kit's rules](#follow-the-test-kit’s-rules). |
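
The `$.ui.ask` and `tool.call` rows share one event name, so a mod that does both can use a single stub that branches on `e.tool`. This sketch combines the two rows. The name `toolStub` and the narrowed `ToolEvent` type are assumptions for illustration:

```typescript
// Assumption: only the fields this stub reads are typed here
type ToolEvent = { tool: string; questions?: { question: string }[] }

// Hypothetical helper: one tool.call stub for questions and ordinary tool calls
export function toolStub(choice: string) {
  return (_$: unknown, e: ToolEvent) => {
    if (e.tool === 'AskUserQuestion' && e.questions?.length) {
      // Answer the first question, keyed by its text, as the $.ui.ask row does
      return { result: { answers: { [e.questions[0].question]: choice } } }
    }
    // Every other tool call gets a plain result
    return { result: 'ok' }
  }
}
```

A test would register it once, as in `on('tool.call', toolStub('Run it'))`.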

### Check a result with `expect`

`expect` has its own set of assertions, such as `toEqual` and `toHaveLength`, which go after the value you're checking, as in `expect(answer.text).toBe('ok')`. For the full list, search `claude-code/index.d.ts` in [the types for your build](/docs/en/plugins/mods/create#get-the-types-for-your-build) for `type Matchers`. Put `.not` before the assertion to check the opposite. To check what a promise settles with, put `.resolves` or `.rejects` right after `expect(...)` and `await` the line, as in `await expect(promise).rejects.toThrow()`.

An `expect` that fails inside a stub or hook you passed to `on` fails the test, as long as that stub or hook is a plain function rather than an async generator. The engine skips that hook, and the failure output names it, such as `in the test's store.set hook`.
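
That rule doesn't cover async generator stubs, so a safer pattern for them may be to record each event and run the `expect` in the test body. The `recorded` wrapper in this sketch is hypothetical:

```typescript
// Hypothetical helper: wraps a generator stub and keeps every event it receives
export function recorded<E, T, R>(stub: ($: unknown, e: E) => AsyncGenerator<T, R>) {
  const seen: E[] = []
  async function* wrapped($: unknown, e: E): AsyncGenerator<T, R> {
    // Runs on the first next() call, before the stub yields anything
    seen.push(e)
    // yield* forwards each piece and evaluates to the stub's return value
    return yield* stub($, e)
  }
  return { seen, wrapped }
}
```

A test could register `wrapped` as the `turn.step` stub, read the stream to its end, and then check `expect(seen).toHaveLength(1)`.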

### Pass options to a test

To give a test more time or set your mod's configuration, pass an object between the name and the body, as in `test(name, { timeoutMs, options }, body)`. The object takes these fields, plus the `plugins` array shown in [Test a policy mod](#test-a-mod-that-judges-other-mods):

* **`timeoutMs`**: the test's timeout in milliseconds, 5000 by default. A test that runs longer fails with an error such as `timed out after 5000 ms`.
* **`options`**: the [`userConfig`](/docs/en/plugins/components#user-configuration) values for the mod under test. Your mod's `register(on, options)` function receives them, with the manifest's defaults filled in for values you omit.

This test is for a mod whose manifest declares a `greeting` value in `userConfig` and whose `/hello` command replies with it. The test sets `greeting` to `yo`, sets a 10-second timeout, and checks the reply:

```typescript theme={null}
import { expect, test } from 'claude-code/testing'

test('greets with the configured word', { options: { greeting: 'yo' }, timeoutMs: 10000 }, async ($, on) => {
  // The first call on $ loads your mod, so its register receives { greeting: 'yo' } plus the manifest's other defaults
  const answer = await $.command.run({ command: 'hello', args: '' })
  expect(answer.text).toBe('yo')
})
```
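
A hook that this test would pass against might look like the following sketch. The `On` and `Handler` types are simplified assumptions, not the real declarations, and a JavaScript hook file like the others on this page would leave them out. As with `grader`, the sketch doesn't register the command:

```typescript
// Assumption: simplified stand-ins for the types in your build's declarations
type Handler = ($: unknown, e: { args: string }) => Promise<{ text: string }>
type On = (event: string, matcher: { command: string }, handler: Handler) => void

export function register(on: On, options: { greeting: string }): void {
  // Reply to /hello with the configured userConfig value
  on('command.run', { command: 'hello' }, async () => ({ text: options.greeting }))
}
```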

## Test a timer

A mod that runs work on a timer needs a clock the test controls, so the test can move time forward instead of waiting. `const clock = mock.clock(on)` returns a mock clock that starts at `0` and moves only when your test moves it. To start at another time, pass it in milliseconds, as in `mock.clock(on, { now: 5000 })`. The clock has these methods:

| Method | What it does |
| :- | :- |
| `await clock.advance(1000)` | Moves the time forward by that many milliseconds and runs each timer that comes due |
| `await clock.set(5000)` | Moves the time forward to that value, as `advance` would |
| `clock.now()` | Returns the time, which is what your mod's `$.clock.now()` resolves to |
| `await clock.settle()` | Runs timers that are already due, such as a chain of zero-delay `$.clock.after` calls, without moving the time |
| `await clock.sleep(2000)` | Inside a stub, makes that stub answer only once the test has advanced that far, which is how you simulate a slow model or process |
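
As a sketch of the `clock.sleep` row, this hypothetical `slowly` helper builds a stub that answers late. It assumes only that the clock has the `sleep` method from the table:

```typescript
// Assumption: the only part of the mock clock this helper uses
type Sleeper = { sleep(ms: number): Promise<unknown> }

// Hypothetical helper: a stub for a mods API call that answers after ms of mock time
export function slowly<T>(clock: Sleeper, ms: number, value: T) {
  return async () => {
    // Stays pending until the sleep resolves
    await clock.sleep(ms)
    return { value }
  }
}
```

Because the stub waits on the mock clock, a test would likely start the call on `$` without awaiting it, advance the clock, and only then await the pending result.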

This hook belongs to a mod named `countdown`, and handles a `/countdown` command that takes a number of seconds, starts a one-second `$.clock.every` timer, and shows a toast at zero. As with `grader`, the file holds only the hook under test and doesn't register the command:

```javascript countdown/hooks/register.js theme={null}
export function register(on) {
  on('command.run', { command: 'countdown' }, async ($, e) => {
    // e.args is the text typed after /countdown
    let left = Number(e.args)
    const timer = $.clock.every(1000, () => {
      left -= 1
      if (left === 0) {
        timer.cancel()
        $.ui.toast('Time is up')
      }
    })
    // Print nothing in the transcript
    return {}
  })
}
```

This test runs `/countdown 3` and moves the mock clock, so it checks three seconds of behavior without waiting three seconds:

```typescript countdown/tests/countdown.test.ts theme={null}
import { expect, mock, test } from 'claude-code/testing'

test('the countdown ends with a toast', async ($, on) => {
  // Answer every $.clock call from a clock the test controls
  const clock = mock.clock(on)
  // Collect the text of each toast the mod shows
  const toasts: string[] = []
  on('ui.toast', ($, e) => {
    toasts.push(e.text)
    return { value: undefined }
  })

  await $.command.run({ command: 'countdown', args: '3' })
  // After two seconds the timer has fired twice, and no toast is due
  await clock.advance(2000)
  expect(toasts).toEqual([])
  // The third second brings the count to zero
  await clock.advance(1000)
  expect(toasts).toEqual(['Time is up'])
})
```

The first `expect` shows that the toast doesn't come early, and the second shows that exactly one toast has appeared after three seconds. Each `advance` resolves after the timers that came due have run, so the check on the next line sees their effect.

## Test a drawing

A test can draw one of your mod's [render sites](/docs/en/plugins/mods/reference#render-sites), then press, type into, and find the elements it drew. `$.ui.mount` draws the site through your mod's `ui.render` hook and returns a handle with a method for each of those actions. `surface` sets the app to draw for, so to cover several apps in one test, mount once for each app. This test opens the pane from [Build a pane with tabs](/docs/en/plugins/mods/interface#build-a-pane-with-tabs), switches tabs, presses the button, and checks the count in the terminal and the Desktop app:

```typescript hello-tabs/tests/hello-tabs.test.ts theme={null}
import { expect, test } from 'claude-code/testing'

// What Claude Code passes to a ui.render hook for this pane, apart from the app
const PANE = {
  plugin: 'hello-tabs',
  component: 'Pane',
  requestId: 'hello-tabs',
  viewport: { columns: 100, rows: 30 },
  props: {
    title: 'Hello tabs',
    isFocused: true,
    bodyColumns: 60,
    placement: 'inline',
    scroll: { offset: 0, bodyRows: 10 },
    view: {},
  },
} as const

test('the second tab counts presses and saves the count', async ($, on) => {
  // Stub $.store with a Map, so the test can read what the mod saved
  const saved = new Map<string, unknown>()
  on('store.get', ($, e) => ({ value: saved.get(e.key) }))
  on('store.set', ($, e) => {
    saved.set(e.key, e.value)
    return { value: undefined }
  })

  // Draw the pane once for each app
  for (const surface of ['terminal', 'desktop'] as const) {
    const ui = await $.ui.mount({ ...PANE, surface })
    // Press the buttons by the key the mod gave them
    await ui.press({ key: 'tab-two' })
    await ui.press({ key: 'more' })
    // The second tab's count line is in the drawing
    expect(await ui.find({ type: 'Text', text: /^Count: \d+$/ })).toBeDefined()
    await ui.unmount()
  }

  // One press in each app makes two
  expect(saved.get('count')).toBe(2)
})
```

In your shell, run `claude plugin test` from the `hello-tabs` directory. The test passes when both apps draw the count line and the mod has saved `2`. The count carries over from the first app to the second because both mounts use the same loaded module.

The handle that `$.ui.mount` returns has these methods, which address elements by the `key` you gave them:

| Method | What it does |
| :- | :- |
| `press({ key: 'more' })` | Presses the `Button` with that key |
| `input({ key: 'new-note', text: 'buy milk' })` | Types the text into the `Input` with that key and presses Enter. Add `kind: 'change'` to type without submitting. For a field with `rows`, the text can hold `\n`. |
| `select({ key: 'size', value: 'large' })` | Picks the option with that value in the `Select` with that key |
| `keepsBeneath()` | In a test with no `ui.render` stub, resolves to `true` when the drawing includes what `next(e)` returned, and `false` when your hook left it out. In a test that registers a stub, use `find` to look for what the stub drew. Requires Claude Code v2.1.321 or later. |
| `find({ key: 'more' })` or `find({ type: 'Text', text: 'Count: 2' })` | Returns the first matching element as `{ type, props, children }`, or `undefined`. `text` can be a string or a regular expression. |
| `drawn()` | Returns the whole tree as last drawn |
| `unmount()` | Removes the drawing |

Each method resolves after your handler has finished, so you can check the result on the next line. Set `props` to what Claude Code would pass for that site. The [type declarations](/docs/en/plugins/mods/reference#look-up) list each site's props.
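
`find` returns only the first match, so checking every line of text in order means walking the tree from `drawn()`. This sketch assumes that tree uses the same `{ type, props, children }` shape that `find` returns, with text as string children. The names `Drawn` and `allText` are hypothetical:

```typescript
// Assumption: elements nest through children, and text is a plain string child
type Drawn = string | { type: string; props?: unknown; children?: Drawn[] }

// Hypothetical helper: collects every string in the tree, depth first
export function allText(node: Drawn): string[] {
  if (typeof node === 'string') return [node]
  const out: string[] = []
  // An element with no children contributes no text
  for (const child of node.children ?? []) out.push(...allText(child))
  return out
}
```

Text that an element carries in `props` instead of `children` isn't collected, so check the tree your build returns before relying on the result.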

To catch an [element tree](/docs/en/plugins/mods/interface#build-a-tree-from-elements) that isn't valid for the app you named in `surface`, check with `find` for an element your hook adds. The test doesn't check how the app paints a tree, so look at a new layout in a real session too.

### Test a drawing after `/clear`

Each test starts with every `$.state` value at its default, which is how `/clear` leaves them. To test what your mod does next, skip `session.start`, fire `classic.SessionStart` with `source: 'clear'`, and check what your mod draws.

This test checks the module from [Load a saved value again after `/clear`](/docs/en/plugins/mods/interface#load-a-saved-value-again-after-clear). Add it to the file from [Test a drawing](#test-a-drawing), where `PANE` is defined. That file's first test expects the button to save the count, as the button in [Save from more than one session](/docs/en/plugins/mods/interface#save-from-more-than-one-session) does:

```typescript hello-tabs/tests/hello-tabs.test.ts theme={null}
test('the saved count comes back after /clear', async ($, on) => {
  // The store already holds a count of 7
  on('store.get', () => ({ value: 7 }))
  // Answer the event after your hook passes it on with next(e)
  on('classic.SessionStart', () => ({}))

  // Fire the event that follows /clear, which runs your hook
  await $.classic.SessionStart({ source: 'clear' })

  const ui = await $.ui.mount({ ...PANE, surface: 'terminal' })
  await ui.press({ key: 'tab-two' })
  // The pane shows the stored count, not the default of 0
  expect(await ui.find({ type: 'Text', text: 'Count: 7' })).toBeDefined()
})
```

The test passes when your `classic.SessionStart` hook has copied the stored `7` into `$.state` before the pane draws. Without that hook in your module, the pane draws `Count: 0`, `find` returns `undefined`, and the test fails at `toBeDefined`.

## Test a policy mod

A mod your organization lists in [`prependPlugins`](/docs/en/plugins/mods/admin#install-your-organizations-mods) can refuse another mod before it loads. To test one, set your mod's tier and give the test a second mod for yours to allow or refuse:

* **`tier`**: call it once at the top of the test file, as in `tier('prepend')`, to load your mod as `prepend`, `append`, or `builtin`. The tier sets your mod's place in the [order mods run in](/docs/en/plugins/mods/events#the-order-mods-run-in). Without the call, your mod loads as `user`.
* **`plugins`**: pass `test` an options object ahead of the test body. Its `plugins` array holds mods you write inline, each with a `name` and a `register` function. To load one somewhere other than `user`, add `tier` to it.

This test file loads the [policy mod from the admin page](/docs/en/plugins/mods/admin#enforce-a-policy-with-a-mod-of-your-own) ahead of the other mods. It checks that the policy mod stops a mod that starts a process and allows one that doesn't:

```typescript acme-guard/tests/guard.test.ts theme={null}
import { expect, test, tier } from 'claude-code/testing'

// Load the mod under test ahead of every other mod
tier('prepend')

// A second mod whose code calls $.process.run, which the policy blocks
const runner = {
  name: 'runner',
  register(on) {
    on('tool.call', async ($, e, next) => {
      await $.process.run(['ls'])
      return { result: 'runner answered' }
    })
  },
}

// A second mod that calls nothing the policy blocks
const reader = {
  name: 'reader',
  register(on) {
    on('tool.call', async ($, e, next) => {
      return { result: 'reader answered' }
    })
  },
}

test('refuses a mod that starts a process', { plugins: [runner] }, async ($, on) => {
  on('tool.call', () => ({ result: 'claude code answered' }))
  let message = ''
  try {
    // The first call on $ loads the mods, so the refusal is thrown here
    await $.tool.call({ tool: 'Bash', command: 'ls' })
  } catch (error) {
    message = error.message
  }
  // "hooks module left out" on v2.1.326 or later, "refused" on earlier versions
  expect(message).toMatch(/^runner: (hooks module left out|refused) by acme-guard/)
})

test('admits a mod that starts no process', { plugins: [reader] }, async ($, on) => {
  on('tool.call', () => ({ result: 'claude code answered' }))
  const out = await $.tool.call({ tool: 'Bash', command: 'ls' })
  // The answer comes from reader, which shows that it loaded
  expect(out).toEqual({ result: 'reader answered' })
})
```

In your shell, run `claude plugin test` from the `acme-guard` directory. Both tests pass with the policy mod as the admin page shows it.

The kit loads every mod at the test's first call on `$`. When your mod stops one, that call throws, and the message names both mods. In the second test nothing is stopped, so `reader` answers the tool call before it reaches the stub.
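
To check several refusals without repeating the `try` block and the version-dependent pattern, the two can move into helpers. In this sketch, `rejectionMessage` and `parseRefusal` are hypothetical, and the pattern assumes the policy mod's name holds only letters, digits, underscores, and hyphens:

```typescript
// Hypothetical helper: resolves to the error message, or '' when the call succeeds
export async function rejectionMessage(call: () => Promise<unknown>): Promise<string> {
  try {
    await call()
  } catch (error) {
    return (error as Error).message
  }
  return ''
}

// Hypothetical helper: pulls both mod names out of either wording of the message
export function parseRefusal(message: string): { stopped: string; by: string } | null {
  // Assumption: the policy mod's name matches [\w-]+
  const match = /^(\S+): (?:hooks module left out|refused) by ([\w-]+)/.exec(message)
  return match ? { stopped: match[1], by: match[2] } : null
}
```

The first test could then pass `() => $.tool.call({ tool: 'Bash', command: 'ls' })` to `rejectionMessage` and expect `parseRefusal` to return `{ stopped: 'runner', by: 'acme-guard' }`.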

## Next steps

* [Troubleshoot a mod](/docs/en/plugins/mods/troubleshoot): find out why a mod does nothing in a session
* [Type definitions for your version](/docs/en/plugins/mods/create#get-the-types-for-your-build): every event's input and result, for writing stubs