# Troubleshoot a mod
Source: https://code.claude.com/docs/en/plugins/mods/troubleshoot

Find out why a Claude Code mod does nothing: match the symptom or message to its cause, look up refusal messages, and read the debug log.

When a mod's module or one of its hooks fails, Claude Code skips it and the session continues, so a broken mod can look like one that does nothing. Start by checking what Claude Code read from your mod and where it reports a problem, then find the symptom or message you have.

## Find out why a mod does nothing

When a mod does nothing, check two things: what Claude Code reads from the mod's files, and the line it writes when it skips something. To check the files, run [`claude plugin validate`](/docs/en/plugins/mods/create#check-what-claude-code-reads-from-your-mod) in your shell with the mod's directory, as in `claude plugin validate ./first-mod`. It catches a bad manifest or a module Claude Code can't read, without starting a session.

Claude Code writes one line naming your mod in cases such as a code error that stops it from loading, a skipped hook, or a refusal by another mod. Whether that line goes to the transcript, the debug log, or stderr depends on the session type:

* **A session that hot-reloads a plugin directory**: a dim line in the transcript. That's an interactive session you started with `--plugin-dir`, or one where [hot reloading is on](/docs/en/plugins/mods/create#ask-claude-for-a-mod) for mods Claude wrote.
* **Any other interactive session, such as one that runs a mod you installed from a marketplace**: the [debug log](#read-the-debug-log). To get one, start the session with `claude --debug`.
* **A `claude -p` run with `--plugin-dir`**: stderr, in the default text output format. A refusal by another mod goes to the debug log.

## Check whether mods can load

To check whether your setup lets mods load at all, without installing one, run `claude plugin test` in your shell, from a directory that doesn't hold a mod. You don't need a session. The message it prints tells you the state:

| Message includes | What it means |
| :- | :- |
| `no hooks module to load` | Mods can load. The command found no mod to test in this directory. |
| `hooks modules are turned off here` | A setting is blocking your mods: `disableAllHooks` in your own settings, or your organization's policy. |
| `hooks modules are turned off in this process: the rollout switch served off` | Anthropic has turned installed mods off remotely. |
| `hooks modules are turned off in this process: the rollout switch was saved off by an earlier session` | The command used a value an earlier session saved, which may be out of date. Start `claude` once to refresh it, then run the command again. |

An organization can also set `allowManagedModsOnly` to allow only its own mods, which this command doesn't report. In that case Claude Code refuses a mod you install, and [a message says why](/docs/en/plugins/mods/troubleshoot#messages-from-the-built-in-guard).
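
If you check this from a script, you can match the command's output against the messages in the table. This is a minimal sketch, assuming you've already captured the output as a string. The function name and the state labels are hypothetical.

```javascript
// The substrings come from the table. The labels are hypothetical.
const MOD_STATES = [
  ['no hooks module to load', 'can-load'],
  ['hooks modules are turned off here', 'blocked-by-setting'],
  ['the rollout switch served off', 'off-remotely'],
  ['the rollout switch was saved off by an earlier session', 'stale-value'],
];

// Return the label of the first substring found in the output.
function classifyModState(output) {
  const match = MOD_STATES.find(([text]) => output.includes(text));
  return match ? match[1] : 'unknown';
}

console.log(classifyModState('no hooks module to load')); // prints "can-load"
```

A `can-load` result doesn't rule out `allowManagedModsOnly`, because the command doesn't report that setting.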

## The mod doesn't load

Nothing the mod adds appears: no command, no drawing, and no change in behavior.

### Your version is too old

See [which version to use and how to check yours](/docs/en/plugins/mods/overview#turn-mods-on-or-off).

### The `mods active` line doesn't name the mod

Nothing the mod adds appears, and the [`mods active` line](/docs/en/plugins/mods/overview#see-which-mods-a-session-loaded) in `/plugin` doesn't name it. The hooks module didn't load. When Claude Code refused it, the debug log has a line that starts with `hooks module`, the mod's name, and `not loaded:`, as in `hooks module first-mod@inline not loaded: disableAllHooks in managed settings` for a mod loaded with `--plugin-dir`.

In the debug log, find the text that follows `not loaded:` and look it up in [Refusal messages](#refusal-messages). If the debug log has no `not loaded:` line for your mod, work through the other entries under [The mod doesn't load](#the-mod-doesn’t-load).
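
That lookup can be sketched as a small helper, assuming you've read the debug log into a string and know the name the log uses for your mod, such as `first-mod@inline`. The name `findRefusal` is hypothetical.

```javascript
// Hypothetical helper: return the text after `not loaded:` for one mod,
// or null when the log has no such line.
function findRefusal(logText, modId) {
  const marker = `hooks module ${modId} not loaded:`;
  // includes() also matches if something precedes the marker on the line.
  const line = logText.split('\n').find((entry) => entry.includes(marker));
  if (line === undefined) return null;
  return line.slice(line.indexOf(marker) + marker.length).trim();
}

const sampleLog =
  'hooks module first-mod@inline not loaded: disableAllHooks in managed settings';
console.log(findRefusal(sampleLog, 'first-mod@inline'));
// prints "disableAllHooks in managed settings"
```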

Some settings stop a mod and leave the rest of its plugin working. [Turn mods on or off](/docs/en/plugins/mods/overview#turn-mods-on-or-off) names them.

### A `claude -p` run prints `hooks module not loaded`

The hooks module was refused. The line starts with the mod's name and goes to stderr, because a non-interactive run has no transcript.

Find the text that follows `not loaded:` in the message and look it up in [Refusal messages](#refusal-messages).

### Refusal messages

Each of these follows `hooks module`, the mod's name, and `not loaded:` in the debug log.

| Message starts with | What it means |
| :- | :- |
| `hooks modules are turned off for installed plugins in this process: the rollout switch served off` | Anthropic has turned installed mods off remotely. |
| `hooks modules are turned off for installed plugins in this process: the rollout switch was saved off by an earlier session` | The session used a value an earlier session saved, which may be out of date. Start Claude Code again to refresh it. |
| `hooks modules a person installed wait for the rollout switch in this process` | In a [cloud session](/docs/en/claude-code-on-the-web), your mods are waiting to load, so send another message. If the line includes `could not be read`, or you see `Mods you installed aren't running in this session`, start a new session instead. |
| `disableAllHooks in managed settings` | Your organization turned off hooks from installed plugins. |
| `only managed plugins and built-in plugins run` | `allowManagedHooksOnly` is set, or `disableAllHooks` is set in a settings file other than managed settings. |
| `installed plugins that are not managed load no hooks module in this mode (--bare)` | You started Claude Code with `--bare`. |
| `another plugin of that name loads first` | Another enabled plugin has the same name as your mod and [holds the name](/docs/en/plugins/loading#hooks-when-two-enabled-plugins-share-a-name), so your hooks module doesn't load. |

### Messages from the built-in guard

The [built-in guard](/docs/en/plugins/mods/admin#know-what-happens-by-default) can refuse a mod or one of its answers or calls. Some messages name the option your organization's administrator sets to change the rule.

| Message contains | What it means | Where it appears |
| :- | :- | :- |
| `mods are limited to your organization's by policy (allowManagedModsOnly)` | Your organization allows only [its own mods](/docs/en/plugins/mods/admin#install-your-organizations-mods), so yours was refused | The debug log, and the transcript in a [session that hot-reloads a plugin directory](#find-out-why-a-mod-does-nothing) |
| `(allowModsToOverrideDenyRules)` | A hook in your mod, such as [`tool.check`](/docs/en/plugins/mods/events#approve-or-refuse-a-tool-call-before-the-user-is-asked), tried to loosen or reword the decision the message names. That decision stands. Return what `await next(e)` gives you, or a stricter decision. | The transcript and the debug log. In a `claude -p` run, the debug log. |
| `the rules and hooks in your settings could not be checked for this call, so it is refused` | The guard failed while checking a call that a mod approved, so it refused the call | The reason Claude reads for the denied call |
| `is not for plugins outside policy to change` | Your mod tried to change an environment variable the guard refuses. Remove that `$.env.set` call. | The error `$.env.set` throws |
| `would be named as a tool of one of the organization's servers` | One cause is a plugin name that matches one of your organization's MCP server or plugin names. Rename the plugin and update hooks that match the tool's old [full name](/docs/en/plugins/mods/api#add-a-tool). If the error stays, ask an administrator whether [`managed-mcp.json`](/docs/en/managed-mcp#deploy-managed-mcp-json) is readable and valid. | The error `$.tool.register` throws |
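
The fix for `(allowModsToOverrideDenyRules)` is to keep or tighten a decision, never loosen or reword it. The sketch below shows that rule. `isRisky` stands in for your own check.

```javascript
// Use the proposed deny only when it's strictly tighter. When the decision is
// already deny, the original object is returned, so its wording is left unchanged.
function keepOrTighten(base, proposed) {
  return base.decision === 'deny' ? base : proposed;
}

// Hypothetical hook: `isRisky` stands in for your own check.
async function checkHook($, e, next) {
  const base = await next(e);
  if (!isRisky(e)) return base;
  const proposed = { decision: 'deny', reason: 'Refused by my check' };
  return keepOrTighten(base, proposed);
}
```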

### `validate` passes and lists no `hooks` line

`hooks/hooks.json` has no `modules` key, or the key is misspelled.

Add `"modules": ["./register.js"]` to that file, or correct the key's spelling.
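
A minimal `hooks/hooks.json` might look like this, assuming the key sits at the top level and the file needs no other keys:

```json
{
  "modules": ["./register.js"]
}
```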

### `hooks module did not load`

The line starts with the mod's name, then `hooks module did not load:` and a reason, which gives the file and line for a syntax error. Claude Code couldn't load the module, for example because its top-level code threw.

Fix the error the reason names.

If the reason ends with `; the version loaded before is unloaded`, no version of the mod is running now. Once you fix the error, run [`/reload-plugins`](/docs/en/plugins/cli-reference#reload-plugins) in the session to load the mod again. If you installed the mod and didn't write it, ask its author to fix the error.
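
One way to keep top-level code from throwing is to move work that can fail into a function that catches the error. In this sketch, the input string, `readOptions`, the `report` callback, and the default value are all hypothetical.

```javascript
// Hypothetical input: the trailing comma makes it invalid JSON.
const RAW_OPTIONS = '{"greeting": "hi",}';

// Calling JSON.parse(RAW_OPTIONS) at the top level would throw while the
// module loads. Inside this function, the error is reported instead.
function readOptions(raw, report) {
  try {
    return JSON.parse(raw);
  } catch (error) {
    report(`bad options: ${error.message}`);
    return { greeting: 'hello' }; // hypothetical default
  }
}

console.log(readOptions(RAW_OPTIONS, () => {}).greeting); // prints "hello"
```

This doesn't help with a syntax error in the module itself, which you still need to fix at the file and line the reason gives.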

### `options do not fit plugin.json userConfig`

The line starts with the mod's name, then `hooks module did not load: options do not fit plugin.json userConfig:` and a reason. An option fails validation against its [`userConfig`](/docs/en/plugins/components#user-configuration) field, such as a number above the field's `max`, or a required field has no value.

Set or change the value. The end of the line names its `pluginConfigs` entry in `settings.json`.
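
The two failures this entry names can be modeled in a few lines. This is a sketch of the idea rather than Claude Code's validator: the `required` flag, the option names, and the problem text are assumptions.

```javascript
// Hypothetical check for two cases: a missing required value and a number
// above the field's `max`. The `required` flag is an assumed field name.
function findOptionProblems(fields, values) {
  const problems = [];
  for (const [name, field] of Object.entries(fields)) {
    const value = values[name];
    if (value === undefined) {
      if (field.required) problems.push(`${name}: no value`);
    } else if (typeof value === 'number' && field.max !== undefined && value > field.max) {
      problems.push(`${name}: ${value} is above max ${field.max}`);
    }
  }
  return problems;
}

// Hypothetical fields and values.
const fields = { rows: { max: 10 }, label: { required: true } };
console.log(findOptionProblems(fields, { rows: 12 }).join('; '));
// prints "rows: 12 is above max 10; label: no value"
```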

### `code nested too deep to scan: more than 2000 scopes`

The line starts with the mod's name, then `hooks module did not load:`, the file, and `code nested too deep to scan: more than 2000 scopes`. A file in a hooks module can't nest scopes, such as functions, blocks, and loops, more than [2,000 deep](/docs/en/plugins/mods/reference#limits). [`claude plugin validate`](/docs/en/plugins/mods/create#check-what-claude-code-reads-from-your-mod) reports the same reason.

Rewrite the code so its scopes nest less deeply.
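
As one example, a chain that puts each case inside the previous `else` block nests one level deeper per case, while a lookup table stays flat however many cases it holds. The functions and values below are hypothetical.

```javascript
// Each extra case adds another nested block.
function labelNested(code) {
  if (code === 1) {
    return 'one';
  } else {
    if (code === 2) {
      return 'two';
    } else {
      return 'other';
    }
  }
}

// Each extra case adds a table entry, and the nesting stays the same.
const LABELS = new Map([
  [1, 'one'],
  [2, 'two'],
]);

function labelFlat(code) {
  return LABELS.get(code) ?? 'other';
}
```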

### `the engine ran out of stack linking the file and its imports`

Code in the hooks module is nested too deeply, or its chain of imports is too long, for Claude Code to load it. The line starts with the mod's name and `hooks module did not load:`, then gives a file's name and this reason.

In that file and the files its imports reach, find the most deeply nested code and rewrite it to nest less, or shorten the chain of imports. If you didn't write the mod, ask its author to fix it.

### `the parser stopped` or `the engine ran out of stack loading the file`

Code in one file of the hooks module is nested so deeply that Claude Code ran out of stack reading it. The line starts with the mod's name and `hooks module did not load:`, then gives that file's name and one of these reasons:

* `code nested too deep to scan (the parser stopped: <message>)`
* `the engine ran out of stack loading the file (code nested too deep): <message>`

The reason gives no line number and doesn't say what kind of code is nested, so look through the file yourself for its most deeply nested part. Rewrite that part to nest less. If you installed the mod and didn't write it, ask its author to fix it.

### No mod loads in a directory you opened for the first time

You haven't answered the trust prompt for the directory.

Start an interactive session in that directory with `claude`, and accept the trust prompt it opens with.

### No installed plugin loads at all

You started Claude Code with `--safe-mode`.

Start Claude Code again without the flag.

### Claude Code stops asking to enable hot reloading

Claude writes a mod in an interactive session, nothing loads, and Claude Code doesn't ask again [whether to enable hot reloading](/docs/en/plugins/mods/create#ask-claude-for-a-mod). If the question closes three times without an answer, hot reloading stays off. This happens, for example, when you set [`askUserQuestionTimeout`](/docs/en/settings-reference#askuserquestiontimeout) and the time passes before you answer. That setting applies here because Claude Code asks in the same [question dialog that `AskUserQuestion` uses](/docs/en/tools-reference#question-auto-continue-timeout). A question you dismiss yourself doesn't count toward the three.

To run the mod, [copy its directory out of the mods folder](/docs/en/plugins/mods/create#use-the-mod-in-other-sessions), then in your shell start a new session with `--plugin-dir`, as in `claude --plugin-dir ~/mods/git-branch`.

## A hook is skipped or a mod is unloaded

### `hook skipped`

The line names the mod and the event, then says `hook skipped:` and a reason, as in `first-mod: tool.call hook skipped: threw Error: boom`. A hook threw, exceeded its [time limit](/docs/en/plugins/mods/reference#limits), or returned a result of the wrong shape. The line appears once for each event and kind of failure until the mod reloads.

Fix the error. The debug log has a line for every occurrence.
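
When a hook does optional work, such as logging, you can keep a throw or a slow call in that work from getting the whole hook skipped. This is a sketch that uses `$.clock.after` for the timer. `withBudget`, `makeHook`, and `report` are hypothetical names.

```javascript
// Reject when `work` takes longer than budgetMs. This stops waiting for
// the work but doesn't cancel it.
async function withBudget($, work, budgetMs) {
  let timer;
  const timeout = new Promise((_, reject) => {
    timer = $.clock.after(budgetMs, () => reject(new Error(`over ${budgetMs}ms`)));
  });
  try {
    return await Promise.race([work(), timeout]);
  } finally {
    timer.cancel();
  }
}

// Build a hypothetical hook that reports a failure, then passes the event on.
function makeHook(work, budgetMs, report) {
  return async ($, e, next) => {
    try {
      await withBudget($, () => work(e), budgetMs);
    } catch (error) {
      report(error.message);
    }
    return next(e);
  };
}
```

Pick a budget below the hook's time limit. Carrying on after a failure suits optional work, but a hook that guards an action may need to refuse instead.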

### `call refused` or `result withheld`

Either line means Claude Code couldn't copy a value to or from a hook that checks an action, such as a `tool.call` hook. Match the [transcript or debug log line](#find-out-why-a-mod-does-nothing) to see whether the action ran:

* `call refused`: Claude Code refused the action in your hook's place
* `result withheld`: what the tool did stays done, and Claude reads a note in place of its result

What Claude gets back can include `could not be given to a hook that checks it` or `a hook that checks this result could not hand back its answer`.

If the line includes `could not be given its argument`, your hook didn't run, so it needs no change. If the line includes `is not plain data: nesting deeper than 28000 levels`, reduce the nesting in the values your hook returns or passes on.
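
To find the value that's too deep, you can measure it before your hook returns it. This sketch counts each object or array as one level. `exceedsDepth` is a hypothetical name.

```javascript
// Return true when objects or arrays nest deeper than `limit` levels.
// This helper counts the outermost object or array as level 1.
function exceedsDepth(value, limit = 28000) {
  // An explicit stack avoids overflowing the call stack on deep values.
  const stack = [[value, 1]];
  while (stack.length > 0) {
    const [current, depth] = stack.pop();
    if (current === null || typeof current !== 'object') continue;
    if (depth > limit) return true;
    for (const child of Object.values(current)) stack.push([child, depth + 1]);
  }
  return false;
}

console.log(exceedsDepth({ a: { b: 1 } }, 1)); // prints true
```

A value that refers to itself also returns `true`, because the walk keeps descending until it passes the limit.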

### `no command.run hook answered it` or `no answer came back`

If you run a command your mod added and see a reply such as `first-mod registered /tally but no answer came back`, check for these causes:

* **No hook answered the command**: the module has no `command.run` hook, the hook's [filter](/docs/en/plugins/mods/events#filter-which-events-a-hook-handles) names a different command, or the hook returned `next(e)`
* **Claude Code skipped the hook**: [`hook skipped`](#hook-skipped) lists the reasons. Passing `focus: false` to [`$.ui.open`](/docs/en/plugins/mods/interface#open-a-pane-at-the-right-time) is one way to get there.

If the module already has a `command.run` hook for the command, look for a `hook skipped` line that names `command.run`, which gives the reason. A [test](/docs/en/plugins/mods/test) that runs the command fails with the same reason.
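
The difference between answering a command and passing it on can be sketched as follows. The `e.command` check stands in for the hook's filter.

```javascript
// Hypothetical command.run hook.
async function commandHook($, e, next) {
  // Returning next(e) doesn't answer the command, so use it only for
  // commands this hook doesn't handle.
  if (e.command !== 'tally') return next(e);
  // Returning { text } answers /tally.
  return { text: 'tally ran' };
}
```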

### `it crashed the hooks worker`

The line starts with the mod's name, as in `first-mod was unloaded: it crashed the hooks worker`. Installed mods share one worker thread. The worker stopped responding or crashed, and Claude Code traced that to this mod and unloaded it. A hook that blocks the thread, such as a loop that never awaits, is one cause.

Fix the hook so it no longer blocks or crashes the worker.
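
For a long loop, one approach is to hand the thread back every so often. This is a sketch that uses `$.clock.after` for the timer. The function names and the summing task are hypothetical.

```javascript
// Wait for a timer so other queued tasks on the thread can run. Awaiting an
// already resolved promise only lets microtasks run, not timers or messages.
const yieldToEventLoop = ($) => new Promise((resolve) => $.clock.after(1, resolve));

// Hypothetical long task: add up values, yielding after every chunk.
async function sumInChunks($, values, chunkSize) {
  let total = 0;
  for (let i = 0; i < values.length; i++) {
    total += values[i];
    if ((i + 1) % chunkSize === 0) await yieldToEventLoop($);
  }
  return total;
}
```

Yielding keeps the worker responsive, but the hook's time limit still applies.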

### `its session.start ran again in a fresh copy`

The line starts with the mod's name and names a `$.prompt.submit`, `$.command.run`, or `$.agent.spawn` call, as in `first-mod: its session.start ran again in a fresh copy; the $.prompt.submit call it had already made was not made again`. Claude Code loaded the mod's module again, for example after the hooks worker crashed and was replaced, and the fresh copy's [`session.start`](/docs/en/plugins/mods/reference#session) hook ran. The call the line names resolved with the result of its first run instead of running again, so your mod doesn't submit the prompt, run the command, or start the subagent twice. The rest of the hook ran as usual.

There's nothing to fix.

Before v2.1.292, the call ran a second time, so the mod submitted the prompt, ran the command, or started the subagent twice.

### `This mod's change didn't load` or `the earlier version is no longer running`

A change to a [mod Claude wrote in this session](/docs/en/plugins/mods/create#ask-claude-for-a-mod) couldn't load. The transcript line starts with the mod's name and ends with the reason:

* `This mod's change didn't load, so the earlier version is still running: <reason>.`
* `This mod didn't load, and the earlier version is no longer running: <reason>.`

Claude doesn't see this line, so paste it into your next message when you ask Claude for a fix.

### `reload failed`

Match the line to find out whether your mod's last working version is still loaded:

* `reload failed, the previous version stays loaded: <reason>`: your mod keeps running its last working version. If your change still fails to load the next time Claude Code reloads all plugins, such as when you run `/reload-plugins`, the last working version unloads.
* `reload failed: <reason>`: run `/plugin` at the Claude Code prompt, and widen the terminal if the [`mods active` line](/docs/en/plugins/mods/overview#see-which-mods-a-session-loaded) cuts off names. If it names the mod, its last working version is still loaded. If it doesn't, or there's no such line, no version is.

Fix what the reason names and save your change. A `reloaded` line shows that it loaded.

### `$.agent.register refused: the hooks module that made the call is no longer loaded`

The line starts with your mod's name, as in `first-mod: $.agent.register refused: the hooks module that made the call is no longer loaded (it was reloaded or removed)`, and the agent isn't registered. Your mod was reloaded or unloaded before the call. A reload loads a fresh copy of the hooks module, and this call came from code still running in the old copy, such as a hook that hadn't returned yet.

If that hook doesn't catch the rejection, it fails and Claude Code [skips it](#hook-skipped). To register the agent from the copy that stays loaded, make the call in your [`session.start`](/docs/en/plugins/mods/api#add-a-command-or-a-tool) hook, which runs again in each fresh copy after a reload.

### `mods that run in the hooks worker are off for this session`

The line reads `hooks: mods that run in the hooks worker are off for this session: it crashed 3 times`. The worker stopped three times and Claude Code couldn't trace the stops to one mod, so it unloaded every mod that isn't built in, including mods your organization installs. This line reaches the transcript in every interactive session.

Run `/reload-plugins` to load them again.

## A tool call is denied

The mod loaded and its hooks run, but a tool call it touched is refused.

### `a hook changed this call's input after the model wrote it`

In auto mode, a denied tool call gives this reason. A hook changed the tool call's input after the [server-side classifier](/docs/en/permission-modes#server-side-classifier-review) reviewed it, so that review doesn't cover what would run. The hook can be a mod's [`tool.call`](/docs/en/plugins/mods/events#guard-or-change-a-tool-call) or [`turn.step`](/docs/en/plugins/mods/events#follow-a-turn) hook, or a [`PreToolUse`](/docs/en/hooks#pretooluse) settings hook. The message doesn't say which.

The message tells Claude to issue the call once more as recorded. If that's denied too, the hook changes the input every time, so turn off the mod or hook, or leave auto mode and approve the call yourself.

> [!NOTE]
>
> In [some interactive terminal sessions and VS Code sessions](/docs/en/hooks#pretooluse-updatedinput-in-auto-mode), the same denial gives the reason `a hook changed this call's input after auto mode reviewed it`. The repeated call there carries the mod's first change, and a `tool.call` hook still runs on it, but a further change is dropped. You don't need to change your mod unless Claude tells you in its reply that [auto mode couldn't check the call](/docs/en/errors#hook-changed-input-after-review).

## A toast appears after a turn is stopped

### `stopped · type a message to continue`

This toast means that after you stopped the turn, for example with Esc, a mod tried to start work on its own and Claude Code didn't let it. Nothing needs fixing. After your next message, mods can start work again and [some of that work comes back](/docs/en/plugins/mods/api#work-your-mod-started-before-the-interruption) on its own. If what you expected from the mod doesn't come back, ask for it again or run the mod's command again.

If you wrote the mod, see [Calls and background work after the user interrupts a turn](/docs/en/plugins/mods/api#calls-and-background-work-after-the-user-interrupts-a-turn).

## A drawing doesn't appear or respond

The mod loaded, but its pane, band, toast, or controls don't behave as you expect.

### Another mod's band shows and yours doesn't

Each mod that draws above the prompt gets its own row, so when yours is missing while another's shows, check for these causes:

* **Your tree doesn't validate**: [write a debug log](#read-the-debug-log), search it for [`ui.render hook skipped`](#a-pane-or-band-is-empty) or [`does not validate`](#ui-render-refused), and fix what the line names.
* **The rows together exceed a limit**: [write a debug log](#read-the-debug-log) and search it for `past the limits of the band`. The rows [share one tree's limits](/docs/en/plugins/mods/reference#limits), so draw a smaller tree, or ask the other mods' authors to.
* **Another mod hides or draws over your row**: if the log has none of these lines, [turn off](/docs/en/plugins/mods/overview#turn-mods-on-or-off) the other mods one at a time. If your row comes back, ask that mod's author to change it.

Before v2.1.323, all mods shared one drawing in the band. A mod that ran [before yours](/docs/en/plugins/mods/events#the-order-mods-run-in) replaced your drawing when it returned a tree without the result of `next(e)` in it. Update Claude Code, or ask that mod's author to make these changes:

* **Keep later mods' drawings**: put the result of `await next(e)` among the children of a `Box` in its tree
* **Keep the tree valid**: don't give that `Box`, or any `Box` around it, a `width`, `height`, `minWidth`, `minHeight`, `position`, `top`, `left`, `right`, `bottom`, `display`, or `overflow` prop
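
Both changes can be sketched together. The `Box` and `Text` elements come from `$.ui.resolve(e)`.

```javascript
// Props the wrapping Box, and any Box around it, must not set.
const BLOCKED_PROPS = [
  'width', 'height', 'minWidth', 'minHeight', 'position',
  'top', 'left', 'right', 'bottom', 'display', 'overflow',
];

// List the blocked props among the props passed to one Box.
function blockedPropsIn(props) {
  return BLOCKED_PROPS.filter((name) => name in props);
}

// Hypothetical band hook that keeps what later mods drew.
async function bandHook($, e, next) {
  const { Box, Text } = $.ui.resolve(e);
  const later = await next(e);
  const mine = Text({ children: ['my row'] });
  return Box({
    flexDirection: 'column',
    // filter(Boolean) drops `later` if it's empty.
    children: [mine, later].filter(Boolean),
  });
}
```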

### A pane or band is empty or shows Claude Code's usual content

The [tree](/docs/en/plugins/mods/interface#build-a-tree-from-elements) your hook returned didn't validate. A [`hook skipped`](#hook-skipped) line [in the transcript or the debug log](#find-out-why-a-mod-does-nothing) names your mod and the reason, as in this one for a `Box` in a pane:

```text theme={null}
first-mod: ui.render hook skipped: returned the wrong shape (a tree Pane refuses: Box prop "flexDirection" must be one of row, column, row-reverse, column-reverse)
```

Fix what the reason names. If the reason is cut short, [write a debug log](#read-the-debug-log) and search it for `a hook returned a tree that does not validate` to read the rest.

If the line instead says `refused:` right after the site's name, as in `ui.render (Pane) refused:`, see [A `ui.render` line says `refused`](#ui-render-refused).

### A `ui.render` line says `refused`

A line that says `ui.render (<site>) refused:`, or a [debug log](#read-the-debug-log) line that says `ui.render (<site>): the chain settled on a tree that does not validate`, means the [tree](/docs/en/plugins/mods/interface#build-a-tree-from-elements) at that site exceeds a [size limit](/docs/en/plugins/mods/reference#limits). Either line names the [render site](/docs/en/plugins/mods/reference#render-sites) and then the reason.

Change the mods that draw at that site so their [`ui.render`](/docs/en/plugins/mods/reference#interface) hooks return smaller trees, or ask their authors to. If the transcript line starts with `hooks`, more than one loaded mod has a `ui.render` hook for that site, so check each of those mods' trees. For rows above the prompt that don't fit the band's limits together, the line reads:

```text theme={null}
hooks: ui.render (AbovePrompt) refused: a row past the limits of the band; nothing was drawn
```

Despite that ending, the rows that fit still draw.

Before v2.1.307, a `refused:` line for any site reported any tree that didn't validate, and for `Pane` and `AbovePrompt` it ended `; the engine drew its own`. On those releases, fix what the reason names.

### `needs a key`, `is drawn twice`, or `key each once`

An element in the tree your `ui.render` hook returns has no valid [`key`](/docs/en/plugins/mods/interface#which-controls-need-a-key), or two elements share one. The following messages each have a fix:

* **`<Input> needs a key` or `<Select> needs a key`**: the element has no `key` prop, or its `key` is empty or isn't a string, as in `key: 3`. Give it a non-empty string as its `key`.
* **`<Button> needs a key`**: give the button a non-empty string as its `key`.
* **`is drawn twice; each takes its own key`**: two elements of the kind the message names have the same `key`, as in `Input "size" is drawn twice; each takes its own key`. Give each element its own `key`.
* **`key each once` from `press` in a [test](/docs/en/plugins/mods/test#test-a-drawing)**: the drawing has more than one button with the key you passed. Buttons with the same label and no `key` prop share that label as their key. Give each button its own `key`.

### A `ui.render` line says `threw while drawn`

The line names the [render site](/docs/en/plugins/mods/reference#render-sites), then says `threw while drawn:` and the error, as in `first-mod: ui.render (ToolUse) threw while drawn: <error>; the engine drew its own`. Claude Code hit that error while drawing the tree your [`ui.render`](/docs/en/plugins/mods/interface#pick-where-to-draw) hook returned, or while drawing the site from the [`props` your hook passed to `next`](/docs/en/plugins/mods/interface#change-what-claude-code-already-draws). The ending `the engine drew its own` means the site shows Claude Code's usual content.

Read the error and fix the value in your hook that caused it.

Before v2.1.289, this error in a transcript row ended the session with [`Claude Code exited after an unrecoverable interface error`](/docs/en/errors#exited-after-an-unrecoverable-interface-error).

### `the module failed without a message`

A [`Client`](/docs/en/plugins/mods/interface#when-a-client-fails) failed with an error that has no message, such as `throw new Error()`. The line in its place reads like `my-mod: Client client/spinner.js: the module failed without a message`.

Find the throw in your `Client`'s code and give the error a message. The line then shows that message.

Before v2.1.289, the line showed `Error` as the reason instead.

### `$.ui.open` runs and no pane appears

Check the call's result. When `isPlaced` is `false`, the start of `reason` says why, as in these cases:

* **`unasked below`**: open the pane from a command or a button, or use [a wider terminal](/docs/en/plugins/mods/interface#when-a-pane-waits-for-a-wider-terminal).
* **`no-surface`**: nothing is attached to draw on, as in a `claude -p` or Agent SDK run. From a `command.run` hook, return `{ text }` instead.
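
In a `command.run` hook, that check might look like the sketch below. It assumes `$.ui.open` takes one options argument and its result can be awaited. `openOrReply`, `paneOptions`, and the reply text are hypothetical.

```javascript
// Hypothetical helper: open a pane, or answer in text when it isn't placed.
async function openOrReply($, paneOptions, text) {
  const result = await $.ui.open(paneOptions); // assumed single-argument call
  if (result.isPlaced) return { text: 'Opened the pane.' };
  // Nothing to draw on, so send the content as text instead.
  if (result.reason.startsWith('no-surface')) return { text };
  // Any other reason: show it so the cause is visible.
  return { text: `The pane didn't open: ${result.reason}` };
}
```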

### A toast doesn't appear

Your mod calls [`$.ui.toast`](/docs/en/plugins/mods/api#show-something-without-starting-a-turn) in an interactive terminal session and you don't see the toast. To confirm that the call ran, look in the [debug log](#read-the-debug-log) for a line with your mod's name and the toast's text, as in `$.ui.toast (first-mod): build finished`. Then check for causes such as these:

* **The line for the call is missing**: look for one that says why Claude Code refused the call, as in `first-mod: $.ui.toast dropped: timeoutMs is a whole number of ms, 1 to 60000`.
* **A pane is holding toasts**: your mod or another one passed [`holdToasts`](/docs/en/plugins/mods/interface#hold-toasts-behind-a-dialog) when it opened the pane that's showing. Close the pane to end the hold. If the pane is yours and is meant to stay open, remove `holdToasts` from its `$.ui.open` call and open the pane again.
* **The toast is under the prompt**: in the [classic renderer](/docs/en/fullscreen#enable-fullscreen-rendering), look under the prompt, on the right. A toast there is one line that starts with the mod's name, rather than a box at the top right.
* **Your mod raised a newer toast**: in the classic renderer, a newer toast from your mod can take the place of one that's showing or waiting to show. The debug log has another line for the older toast, which ends with `gave way, cut short` when it was showing, or `gave way, unseen` when it never appeared. To show both messages, put them in one toast.
* **The toast ran out of time undrawn**: in fullscreen rendering, Claude Code draws at most three toasts at a time, so a toast can run out of time before it's drawn. The debug log has another line for that toast, which ends with `left the stack, never drawn`. When your mod raises several at once, put the messages in one toast.
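
A small helper can cover three of these causes by merging messages into one toast and keeping `timeoutMs` a whole number from 1 to 60000. This is a sketch: `combineToasts`, the separator, and the returned object's shape are assumptions, so pass the two values to `$.ui.toast` in the form its reference describes.

```javascript
// Hypothetical helper. Assumes timeoutMs is a finite number.
function combineToasts(messages, timeoutMs) {
  return {
    text: messages.join('; '), // one toast instead of several
    // Round to whole milliseconds, then clamp to the range 1 to 60000.
    timeoutMs: Math.min(60000, Math.max(1, Math.round(timeoutMs))),
  };
}

const toast = combineToasts(['build finished', 'tests passed'], 90000.5);
console.log(toast.text); // prints "build finished; tests passed"
console.log(toast.timeoutMs); // prints 60000
```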

Before v2.1.290, Claude Code dropped a toast raised within two seconds of the last one it showed for your mod, and the debug log line for the dropped toast said `within 2000ms of the last; dropped`.

### The band shows `plugin panel hidden`

The band is [collapsed](/docs/en/plugins/mods/interface#when-the-user-collapses-the-band). It collapses when you press Ctrl+X then Ctrl+A, or the keys you bound in their place, and in [fullscreen rendering](/docs/en/fullscreen) when you click the `[-]` on its first row. It stays collapsed until you expand it or start Claude Code again, and meanwhile no hotkey or `action` binding presses a button in it.

To expand the band, press the keys the row names, Ctrl+X then Ctrl+A by default, or in fullscreen rendering click the row.

### Hotkeys do nothing

Your pane or band doesn't have keyboard focus, your button is in a collapsed band, another mod uses the same key, or the drawing is in the VS Code extension.

* **No keyboard focus**: press Ctrl+X then Tab or, in [fullscreen rendering](/docs/en/fullscreen), click the pane or band. To have the pane take focus when it opens, open it with `focus: true` from a command.
* **The button is in a collapsed band**: the band shows one dim row that starts with `▸ plugin panel hidden`. Press the keys the row names, Ctrl+X then Ctrl+A by default, to [expand it](#plugin-panel-hidden).
* **Another mod's row in the band uses the same hotkey**: in the terminal, the key presses neither button. To check, [turn off](/docs/en/plugins/mods/overview#turn-mods-on-or-off) the other mods that draw rows, one at a time, until the key works. Change your button's `hotkey`, or ask that mod's author to change theirs.
* **In the VS Code extension, where buttons have no hotkeys**: click the button, or press Enter on it once it has focus.

### A drawing works in the terminal and not in the Desktop app or VS Code

Either that app doesn't draw the site or element, or the session is one where the VS Code extension draws nothing for mods. The mod's other hooks still run. Check for these causes:

* **The site or element isn't drawn in that app**: look up your site in the [render sites](/docs/en/plugins/mods/reference#render-sites) table and your elements in the [elements](/docs/en/plugins/mods/interface#build-a-tree-from-elements) table. For an element the app lacks, check `e.surface` in the hook and return a tree the app can draw.
* **The VS Code extension is older than 2.1.299**: the chat panel draws for mods from extension version 2.1.299. Check the version in VS Code's Extensions view and update the extension there.
* **The extension is older than 2.1.304 and the session doesn't fetch feature flags**: update the extension, or run `claude` in VS Code's integrated terminal instead. Sessions on Amazon Bedrock, Google Cloud's Agent Platform, or Microsoft Foundry skip the fetch. For the others that skip it, such as a [Claude apps gateway](/docs/en/claude-apps-gateway) session, see [Features that need feature-flag fetching](/docs/en/env-vars#features-that-need-feature-flag-fetching).
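
The `e.surface` check for an element an app lacks can be sketched as an allow list. The surface value, the function name, and the trees are placeholders, so look up the real surface values before you use it.

```javascript
// Surfaces that can draw the richer tree. Replace the placeholder with real values.
const RICH_SURFACES = new Set(['your-tested-surface']);

// Return the richer tree only where it's known to draw.
function pickTree(e, richTree, plainTree) {
  return RICH_SURFACES.has(e.surface) ? richTree : plainTree;
}

console.log(pickTree({ surface: 'some-other-app' }, 'rich', 'plain')); // prints "plain"
```

With an allow list, a surface you haven't tested gets the simpler tree.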

## An audio clip doesn't play

If [`$.audio.play`](/docs/en/plugins/mods/reference#look-up) is silent in a [cloud session](/docs/en/claude-code-on-the-web) in the Desktop app's Code tab, check whether sound is off, whether the window has focus, and whether the call rejects:

* **Sound is off**: once the app receives a clip, a speaker button appears in the session's title bar. If the button is crossed out, select it to turn on sound, then trigger the clip again.
* **The window doesn't have focus, or a permission prompt or question is waiting**: a clip that starts then is skipped unless it loops. Click in the window or respond, then trigger the clip again.
* **The call rejects**: catch the error and pass `error.message` to [`$.ui.log`](/docs/en/plugins/mods/api#show-something-without-starting-a-turn), then fix the cause it names. If the message includes `the app that shows this session can't play the clip`, convert the clip to a PCM WAV file of at most 1 MiB.
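
One way to convert a clip and check it against that limit is sketched here. The function names are hypothetical, `ffmpeg` and the mono 22,050 Hz format are choices made for this example, and the check assumes the `fmt ` chunk comes directly after the WAV header:

```bash theme={null}
# Hypothetical helper: converts $1 to 16-bit mono PCM WAV at $2.
# Assumes ffmpeg is installed.
to_pcm_wav() {
  ffmpeg -i "$1" -ac 1 -ar 22050 -c:a pcm_s16le "$2"
}

# Prints $3 bytes of file $1, starting at offset $2, as lowercase hex.
hex_at() {
  od -An -tx1 -j"$2" -N"$3" "$1" 2>/dev/null | tr -d ' \n'
}

# Hypothetical helper: prints the first problem it finds in clip $1, or "ok".
check_clip() {
  local size
  size=$(( $(wc -c < "$1") ))
  # Bytes 0-3 spell RIFF and bytes 8-11 spell WAVE.
  if [ "$(hex_at "$1" 0 4)$(hex_at "$1" 8 4)" != "5249464657415645" ]; then
    echo "not a WAV file"
  # Assumes "fmt " is the first chunk, so bytes 20-21 hold the format code.
  # Code 1, stored little-endian, means PCM.
  elif [ "$(hex_at "$1" 20 2)" != "0100" ]; then
    echo "not PCM"
  elif [ "$size" -gt 1048576 ]; then
    echo "larger than 1 MiB"
  else
    echo "ok"
  fi
}
```

Run it as `to_pcm_wav clip.mp3 clip.wav && check_clip clip.wav`, with your own file names. At 22,050 samples per second and 2 bytes per sample, audio takes 44,100 bytes per second, so 1 MiB holds a little under 24 seconds.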

If the clip stays silent after these checks, or the speaker button is missing, follow [Find out why a mod does nothing](#find-out-why-a-mod-does-nothing).

## An edit or a value is lost

The mod runs, but a change you made or a value it kept is missing.

### Your edits don't take effect

If your plugin was [copied at install](/docs/en/plugins/loading#in-place-and-copied-plugins), Claude Code runs that copy, so edits to your working copy don't reach it.

Develop with `--plugin-dir` pointed at your working copy, as in `claude --plugin-dir ./first-mod`.
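
To confirm this is the cause, you can compare the two directories. In this sketch the function name is hypothetical, and you supply the path of the installed copy yourself:

```bash theme={null}
# Hypothetical helper: compares working copy $1 with installed copy $2.
# diff lists each file that differs or exists on one side only.
# The .git directory is skipped because it isn't part of the mod's code.
compare_copies() {
  if diff -rq -x .git "$1" "$2"; then
    echo "identical"
  fi
}
```

If it lists the files you edited, the installed copy is likely missing your changes.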

### A value resets when the module reloads

Module-level variables are re-initialized on each reload.

[Keep the value in `$.state` or `$.store`](/docs/en/plugins/mods/interface#keep-state).

### A value resets after `/clear`, `/resume`, or `/branch`

A value resets, or a saved value is replaced by its default. Each of those commands resets `$.state` to its defaults, and `session.start` doesn't fire again, so a value you load there isn't loaded a second time.

[Load the saved value again](/docs/en/plugins/mods/interface#load-a-saved-value-again-after-clear) in a `classic.SessionStart` hook.

### A key your `settings.read` hook returns doesn't take effect

If you return permission rules or `env` when [Claude Code reads settings](/docs/en/plugins/mods/events#settings-read-hook), the rules aren't checked on tool calls and the `env` entries don't become environment variables. Use a [settings file](/docs/en/settings) for both, or [`$.env.set`](/docs/en/plugins/mods/api#reach-files-processes-and-the-network) for `env`.
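
As a minimal sketch, this puts a permission rule and an `env` entry in a project's `.claude/settings.json`. The function name, the `Read(./.env)` rule, and the `FIRST_MOD_MODE` variable are examples, so replace them with the values your hook returned:

```bash theme={null}
# Hypothetical helper: creates .claude/settings.json under project directory $1.
write_project_settings() {
  local file="$1/.claude/settings.json"
  # Leave an existing file alone so its other keys aren't lost.
  if [ -e "$file" ]; then
    echo "$file exists; add the keys to it by hand" >&2
    return 1
  fi
  mkdir -p "$1/.claude"
  # The deny rule and the variable name are placeholders for your own values.
  cat > "$file" <<'EOF'
{
  "permissions": { "deny": ["Read(./.env)"] },
  "env": { "FIRST_MOD_MODE": "debug" }
}
EOF
}
```

Run it from the project root as `write_project_settings .`.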

For another key, check [which mods get `settings.read` and from which version](/docs/en/plugins/mods/events#settings-read-hook), then search the [debug log](#read-the-debug-log) for `settings.read` and look for one of these lines:

| Log line | Meaning and step |
| :- | :- |
| `settings.read hook skipped`, after your mod's name | Your hook failed. [Fix the error the line reports](#hook-skipped). |
| `settings.read bypassed by cc-plugin-sec-default`, later on a line that names your mod | The [built-in guard](/docs/en/plugins/mods/admin#know-what-happens-by-default) skipped your hook. Ask your organization's administrator to [install the mod as one of the organization's mods](/docs/en/plugins/mods/admin#install-your-organizations-mods). |
| `settings.read: the answer for <key> is no value the key can hold` | Claude Code refused the value a hook returned for that key. The hook may be yours or another mod's. Follow [the step for your case](#settings-read-key-refused). |
| `settings.read: the merge never settles for <key>` | The keys the line names keep the settings sources' values. Set them in a settings file. |
| `answered settings.read without next()`, after a mod's name | If the named mod [runs before yours](/docs/en/plugins/mods/events#the-order-mods-run-in), your hook didn't run when that line was logged. [Turn that mod off](/docs/en/plugins/mods/overview#turn-mods-on-or-off), or, if your organization deployed it, ask your administrator to turn it off. |
| `settings.read: refused to the engine` | Claude Code's request for settings was refused, so your value didn't apply. [Find what refused it](#settings-read-refused). |
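
To search for all six lines at once, a sketch like this one should work. The function name is hypothetical, and it assumes the fixed text in the table appears unchanged in your log:

```bash theme={null}
# Hypothetical helper: prints each line of debug log $1 that matches a table row.
# -F matches the text literally, and -n adds the line number.
settings_read_lines() {
  grep -nF \
    -e 'settings.read hook skipped' \
    -e 'settings.read bypassed by cc-plugin-sec-default' \
    -e 'is no value the key can hold' \
    -e 'settings.read: the merge never settles for' \
    -e 'answered settings.read without next()' \
    -e 'settings.read: refused to the engine' \
    "$1"
}
```

Run it as `settings_read_lines ./mod-debug.log`. No output means none of the table's lines were logged.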

If no line explains the key, check the mods that run before yours for a `settings.read` hook that [changes the key](/docs/en/plugins/mods/events#settings-read-example). If you find one, turn that mod off, or, if your organization deployed it, ask your administrator to turn it off. If no hook changes the key, set it in a settings file.

### `the answer for <key> is no value the key can hold`

This [debug log](#read-the-debug-log) line means Claude Code refused the value a [`settings.read`](/docs/en/plugins/mods/events#settings-read-hook) hook returned for the named key. The refusal covers only that key:

```text theme={null}
settings.read: the answer for <key> is no value the key can hold; the settings' own value stands
```

The value returned for the named key didn't fit that key's schema, for example by type or by range.

* **Your value doesn't fit the key's schema**: return one the key's [settings reference](/docs/en/settings-reference) entry allows.
* **Your value fits**: the value that doesn't fit came from another mod's `settings.read` hook. To find that mod, follow [the steps to turn off mods one at a time](#settings-read-refused). Search each new log for this line instead of `refused to the engine`.

While the value doesn't fit, the key keeps the value merged from the settings sources before any hook answered. The line calls it the settings' own value.
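
When the log has many of these lines, you can list each refused key once. This sketch uses a hypothetical function name and assumes the line keeps the wording shown above:

```bash theme={null}
# Hypothetical helper: prints each key that debug log $1 reports as refused.
# sed keeps the text between the line's fixed parts, and sort -u drops repeats.
refused_keys() {
  sed -n 's/.*settings\.read: the answer for \(.*\) is no value the key can hold.*/\1/p' "$1" |
    sort -u
}
```

Run it as `refused_keys ./mod-debug.log`, then look up each key in the settings reference.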

### `settings.read: refused to the engine`

This [debug log](#read-the-debug-log) line means Claude Code's [request for settings](/docs/en/plugins/mods/events#settings-read-hook) was refused, so it discarded every hook's value.

If a `settings.read` hook refused with [`{ deny: reason }`](/docs/en/plugins/mods/events#settings-read-returns), the line shows that hook's reason:

```text theme={null}
settings.read: refused to the engine (engine: $.settings.read: <reason>); the settings' own values stand
```
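
Because the reason sits between fixed text, you can pull it out of the log and look for it in a mod's directory. In this sketch the function names are hypothetical, and it assumes the line keeps this wording:

```bash theme={null}
# Hypothetical helper: prints each distinct refusal reason in debug log $1.
refusal_reasons() {
  sed -n 's/.*refused to the engine (engine: \$\.settings\.read: \(.*\)); the settings. own values stand.*/\1/p' "$1" |
    sort -u
}

# Hypothetical helper: searches mod directory $2 for each reason in log $1.
find_refusal_source() {
  refusal_reasons "$1" | while IFS= read -r reason; do
    # -F matches the reason literally; report it when no file contains it.
    grep -rnF -- "$reason" "$2" || echo "not found: $reason"
  done
}
```

Run it as `find_refusal_source ./mod-debug.log ./first-mod`. A reason your code builds at run time won't match in full, so try a fixed part of it by hand.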

Search your code for the reason in the parentheses:

* **Your code has it**: your hook refused the request. Make it return `{ value }` when [`next.origin`](/docs/en/plugins/mods/events#settings-read-origin) shows that Claude Code is reading settings.
* **Your code doesn't have it**: [turn off](/docs/en/plugins/mods/overview#turn-mods-on-or-off) your other mods one at a time. For a mod your organization deployed, ask your administrator to turn it off. After each one:
  1. Start the session from your shell with `claude --debug-file ./settings-read-2.log`, followed by the flags you originally started it with. Use a new path each time.
  2. Search that file for `refused to the engine`.
  3. If the line is there, turn off the next mod and repeat. If it's gone, the last mod you turned off refused the request, so keep it off.
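
Because each round writes its own file, you can check several rounds together. This sketch uses a hypothetical function name and takes the search text as its first argument:

```bash theme={null}
# Hypothetical helper: reports whether text $1 appears in each log that follows.
check_rounds() {
  local pattern="$1"
  local log
  shift
  for log in "$@"; do
    if grep -qF -- "$pattern" "$log"; then
      echo "$log: present"
    else
      echo "$log: gone"
    fi
  done
}
```

List the logs in the order you wrote them, as in `check_rounds 'refused to the engine' ./settings-read-2.log ./settings-read-3.log`. The first log marked `gone` points to the mod you turned off just before that round.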

If the line remains after every other mod is off, set the keys your hook returns in a [settings file](/docs/en/settings). Values from a settings file still apply while this line appears.

## Read the debug log

The debug log has a line for every module Claude Code loads or refuses, every hook that fails, and every result it refuses, so it's where to look when the transcript shows nothing. To write one, in your shell start Claude Code with `--debug`, or with `--debug-file <path>` to choose where it goes:

```bash theme={null}
claude --debug-file ./mod-debug.log --plugin-dir ./first-mod
```

In another terminal, follow the file and filter for your mod's name:

```bash theme={null}
tail -f ./mod-debug.log | grep first-mod
```

A mod that loaded has a line that names it and lists the events it handles. A mod loaded with `--plugin-dir` appears under its name followed by `@inline`:

```text theme={null}
hooks module first-mod@inline loaded (worker, environment 2, tier user); events: session.start,tool.call,command.run,ui.render
```
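
To check that an event you expect is in that list, you can print the events one per line. This sketch uses a hypothetical function name and assumes the load line has the form shown above, with the events last:

```bash theme={null}
# Hypothetical helper: prints the events that mod $2 handles, per debug log $1.
# $2 is the name as logged, such as first-mod@inline.
# tail keeps the most recent load line when the log has more than one.
mod_events() {
  grep -F "hooks module $2 loaded" "$1" |
    tail -n 1 |
    sed -n 's/.*; events: //p' |
    tr ',' '\n'
}
```

Run it as `mod_events ./mod-debug.log first-mod@inline`. No output suggests the module didn't load, so search the log for the mod's name to find the reason.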

To write your own lines in the log, call [`$.ui.log`](/docs/en/plugins/mods/api#show-something-without-starting-a-turn) with a second argument, as in `$.ui.log('message', { to: 'debug' })`. Without the second argument, `$.ui.log` adds a dim line to the transcript.

## Next steps

* [Test a mod](/docs/en/plugins/mods/test): catch problems before they reach a session
* [Troubleshoot plugins](/docs/en/plugins/troubleshooting): problems with installing and loading a plugin that aren't specific to mods